---
title: MCP connector
url: https://platform.claude.com/docs/en/agents-and-tools/mcp-connector
description: Connect to remote MCP servers directly from the Messages API without an MCP client, and allowlist, denylist, or configure individual tools.
featureMetadata:
  status: beta
  betaHeader: mcp-client-2026-11-21
  zdr:
    eligibility: not-eligible
    note: Data retained according to standard policy.
  supportedModels:
    - claude-fable-5-2
    - claude-mythos-5-2
    - claude-fable-5-1
    - claude-mythos-5-1
    - claude-fable-5
    - claude-mythos-5
    - claude-mythos-preview
    - claude-opus-5-6
    - claude-opus-5-5
    - claude-opus-5
    - claude-sonnet-5-6
    - claude-sonnet-5-5
    - claude-sonnet-5
    - claude-haiku-5-5
    - claude-haiku-4-5-20251001
    - claude-opus-4-8
    - claude-opus-4-7
    - claude-opus-4-6
    - claude-sonnet-4-6
    - claude-opus-4-5-20251101
  supportedPlatforms:
    Claude API: beta
    Claude Platform on AWS: beta
    Claude Models on Google Cloud (Anthropic managed): beta
    Microsoft Foundry: beta
---

**API support**: Usage differs by product.

* **Messages API**: Pass `mcp_servers` and a matching `mcp_toolset` in `tools` on each request.
* **Managed Agents**: Declare MCP servers on the agent. Each session supplies credentials by referencing a vault, so secrets stay out of the agent definition.

Claude’s Model Context Protocol (MCP) connector lets you connect to remote MCP servers directly from the Messages API without a separate MCP client.

<Note>
  The previous version of this feature (`mcp-client-2025-04-04`) is deprecated. See [Deprecated version: mcp-client-2025-04-04](https://platform.claude.com/docs/en/agents-and-tools/mcp-connector#deprecated-version-mcp-client-2025-04-04).
</Note>

## Key features

* **Direct API integration:** Connect to MCP servers without implementing an MCP client
* **Tool calling support:** Access MCP tools through the Messages API
* **Flexible tool configuration:** Enable all tools, allowlist specific tools, or denylist unwanted tools
* **Per-tool configuration:** Configure individual tools with custom settings
* **OAuth authentication:** Connect to authenticated servers with OAuth Bearer tokens
* **Multiple servers:** Connect to multiple MCP servers in a single request
* **Images:** [Get images from MCP tools](https://platform.claude.com/docs/en/agents-and-tools/mcp-connector#mcp-tool-images), such as charts and screenshots

## When Claude uses MCP tools

Once an MCP server is connected, Claude calls its tools when the user’s request maps to a tool’s described capability, either explicitly (“search Jira for open bugs”) or implicitly (“what’s blocking the release?” with a Jira server attached).

Claude does **not** call an MCP tool for general knowledge questions about a connected service. With a Notion server attached, Claude answers “how do Notion databases work?” directly, while “what’s in my Projects database?” triggers the tool.

You can steer how readily Claude calls MCP tools through your system prompt. See [When Claude uses tools](https://platform.claude.com/docs/en/agents-and-tools/tool-use/overview#when-claude-uses-tools) for general guidance and example phrasings.
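
As a minimal sketch, these request parameters add a system prompt that tells Claude when to query a Jira server and when to answer directly. The server name `jira-mcp`, its URL, and the prompt wording are hypothetical, so treat the wording as a starting point to test rather than a guaranteed phrasing:

```python
params = {
    "model": "claude-opus-5-6",
    "max_tokens": 1000,
    # Illustrative wording (assumption): tune it against your own prompts.
    "system": (
        "Use the Jira tools whenever the user asks about the state of our "
        "issues, sprints, or releases. Answer general questions about how "
        "Jira works without calling a tool."
    ),
    "messages": [{"role": "user", "content": "What's blocking the release?"}],
    # Hypothetical server name and URL: replace them with your own.
    "mcp_servers": [
        {
            "type": "url",
            "url": "https://jira-mcp.example.com/sse",
            "name": "jira-mcp",
        }
    ],
    "tools": [{"type": "mcp_toolset", "mcp_server_name": "jira-mcp"}],
    "betas": ["mcp-client-2025-11-20"],
}
```

With the Python SDK, you can send these parameters with `client.beta.messages.create(**params)`.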

## Limitations

* Of the features in the [MCP specification](https://modelcontextprotocol.io/introduction#explore-mcp), only [tool calls](https://modelcontextprotocol.io/docs/concepts/tools) are currently supported.
* The server must be publicly exposed through HTTP. The connector supports both the Streamable HTTP and SSE transports. Local STDIO servers cannot be connected directly.

## Using the MCP connector in the Messages API

The MCP connector uses two components:

1. **MCP server definition** (`mcp_servers` array): Defines server connection details (URL, authentication)
2. **MCP toolset** (`tools` array): Selects which of the server’s tools to enable and sets their options
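
The two components are linked by name: a toolset’s `mcp_server_name` matches a server’s `name`. The following sketch generates both arrays from one mapping so the names stay in sync when you connect several servers. The helper `build_mcp_params` and the `calendar-mcp` server are hypothetical, and the sketch assumes servers that need no token:

```python
def build_mcp_params(servers: dict[str, str]) -> dict:
    """Hypothetical helper: map {name: url} to matching request arrays."""
    return {
        # One connection definition per server.
        "mcp_servers": [
            {"type": "url", "url": url, "name": name}
            for name, url in servers.items()
        ],
        # One toolset per server, with default configuration.
        "tools": [
            {"type": "mcp_toolset", "mcp_server_name": name} for name in servers
        ],
    }


mcp_params = build_mcp_params(
    {
        "example-mcp": "https://example-server.modelcontextprotocol.io/sse",
        "calendar-mcp": "https://calendar.example.com/mcp",  # hypothetical
    }
)
```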

### Basic example

This example enables all tools from an MCP server with default configuration:

<CodeGroup>
  ```bash cURL
  curl https://api.anthropic.com/v1/messages \
    -H "Content-Type: application/json" \
    -H "X-API-Key: $ANTHROPIC_API_KEY" \
    -H "anthropic-version: 2026-10-21" \
    -H "anthropic-beta: mcp-client-2025-11-20" \
    -d '{
      "model": "claude-opus-5-6",
      "max_tokens": 1000,
      "messages": [{"role": "user", "content": "What tools do you have available?"}],
      "mcp_servers": [
        {
          "type": "url",
          "url": "https://example-server.modelcontextprotocol.io/sse",
          "name": "example-mcp",
          "authorization_token": "YOUR_TOKEN"
        }
      ],
      "tools": [
        {
          "type": "mcp_toolset",
          "mcp_server_name": "example-mcp"
        }
      ]
    }'
  ```

  ```bash CLI
  ant beta:messages create --beta mcp-client-2025-11-20 <<'YAML'
  model: claude-opus-5-6
  max_tokens: 1000
  messages:
    - role: user
      content: What tools do you have available?
  mcp_servers:
    - type: url
      url: https://example-server.modelcontextprotocol.io/sse
      name: example-mcp
      authorization_token: YOUR_TOKEN
  tools:
    - type: mcp_toolset
      mcp_server_name: example-mcp
  YAML
  ```

  ```python Python
  import anthropic

  client = anthropic.Anthropic()

  response = client.beta.messages.create(
      model="claude-opus-5-6",
      max_tokens=1000,
      messages=[{"role": "user", "content": "What tools do you have available?"}],
      mcp_servers=[
          {
              "type": "url",
              "url": "https://example-server.modelcontextprotocol.io/sse",
              "name": "example-mcp",
              "authorization_token": "YOUR_TOKEN",
          }
      ],
      tools=[{"type": "mcp_toolset", "mcp_server_name": "example-mcp"}],
      betas=["mcp-client-2025-11-20"],
  )

  print(response)
  ```

  ```typescript TypeScript
  import Anthropic from "@anthropic-ai/sdk";

  const anthropic = new Anthropic();

  const response = await anthropic.beta.messages.create({
    model: "claude-opus-5-6",
    max_tokens: 1000,
    messages: [
      {
        role: "user",
        content: "What tools do you have available?"
      }
    ],
    mcp_servers: [
      {
        type: "url",
        url: "https://example-server.modelcontextprotocol.io/sse",
        name: "example-mcp",
        authorization_token: "YOUR_TOKEN"
      }
    ],
    tools: [
      {
        type: "mcp_toolset",
        mcp_server_name: "example-mcp"
      }
    ],
    betas: ["mcp-client-2025-11-20"]
  });

  console.log(response);
  ```

  ```csharp C#
  using Anthropic;
  using Anthropic.Models.Beta;
  using Anthropic.Models.Beta.Messages;
  using Messages = Anthropic.Models.Messages;

  AnthropicClient client = new();

  var parameters = new MessageCreateParams
  {
      Model = Messages::Model.ClaudeOpus5_6,
      MaxTokens = 1000,
      Messages = new List<BetaMessageParam>
      {
          new BetaUserMessageParam { Content = "What tools do you have available?" }
      },
      McpServers = new List<BetaRequestMcpServerUrlDefinition>
      {
          new()
          {
              Url = "https://example-server.modelcontextprotocol.io/sse",
              Name = "example-mcp",
              AuthorizationToken = "YOUR_TOKEN"
          }
      },
      Tools = new List<BetaToolUnion>
      {
          new BetaMcpToolset("example-mcp")
      },
      Betas = [AnthropicBeta.McpClient2025_11_20]
  };

  var message = await client.Beta.Messages.Create(parameters);
  Console.WriteLine(message);
  ```

  ```go Go
  package main

  import (
  	"context"
  	"fmt"
  	"log"

  	"github.com/anthropics/anthropic-sdk-go/v2"
  )

  func main() {
  	client := anthropic.NewClient()

  	response, err := client.Beta.Messages.New(context.TODO(), anthropic.BetaMessageNewParams{
  		Model:     anthropic.ModelClaudeOpus5_6,
  		MaxTokens: 1000,
  		Messages: []anthropic.BetaMessageParam{
  			anthropic.NewBetaUserMessage(anthropic.NewBetaTextBlock("What tools do you have available?")),
  		},
  		MCPServers: []anthropic.BetaRequestMCPServerURLDefinitionParam{
  			{
  				URL:                "https://example-server.modelcontextprotocol.io/sse",
  				Name:               "example-mcp",
  				AuthorizationToken: anthropic.String("YOUR_TOKEN"),
  			},
  		},
  		Tools: []anthropic.BetaToolUnionParam{
  			{OfMCPToolset: &anthropic.BetaMCPToolsetParam{
  				MCPServerName: "example-mcp",
  			}},
  		},
  		Betas: []anthropic.AnthropicBeta{
  			anthropic.AnthropicBetaMCPClient2025_11_20,
  		},
  	})
  	if err != nil {
  		log.Fatal(err)
  	}
  	fmt.Println(response)
  }
  ```

  ```java Java
  import com.anthropic.models.beta.messages.BetaMcpToolset;
  // ...
  import com.anthropic.models.beta.messages.BetaRequestMcpServerUrlDefinition;
  // ...

  void main() {
      AnthropicClient client = AnthropicOkHttpClient.fromEnv();

      MessageCreateParams params = MessageCreateParams.builder()
          .model(Model.CLAUDE_OPUS_5_6)
          .maxTokens(1000L)
          .addUserMessage("What tools do you have available?")
          .addMcpServer(BetaRequestMcpServerUrlDefinition.builder()
              .url("https://example-server.modelcontextprotocol.io/sse")
              .name("example-mcp")
              .authorizationToken("YOUR_TOKEN")
              .build())
          .addTool(BetaMcpToolset.builder()
              .mcpServerName("example-mcp")
              .build())
          .addBeta(AnthropicBeta.MCP_CLIENT_2025_11_20)
          .build();

      BetaMessage response = client.beta().messages().create(params);
      IO.println(response);
  }
  ```

  ```php PHP
  <?php

  require_once __DIR__ . '/vendor/autoload.php';

  use Anthropic\Client;

  $client = new Client();

  $message = $client->beta->messages->create(
      maxTokens: 1000,
      messages: [
          ['role' => 'user', 'content' => 'What tools do you have available?']
      ],
      model: 'claude-opus-5-6',
      mcpServers: [
          [
              'type' => 'url',
              'url' => 'https://example-server.modelcontextprotocol.io/sse',
              'name' => 'example-mcp',
              'authorization_token' => 'YOUR_TOKEN',
          ],
      ],
      tools: [
          [
              'type' => 'mcp_toolset',
              'mcp_server_name' => 'example-mcp',
          ],
      ],
      betas: ['mcp-client-2025-11-20'],
  );

  echo $message;
  ```

  ```ruby Ruby
  require "anthropic"

  client = Anthropic::Client.new

  response = client.beta.messages.create(
    model: "claude-opus-5-6",
    max_tokens: 1000,
    messages: [
      { role: "user", content: "What tools do you have available?" }
    ],
    mcp_servers: [
      {
        type: "url",
        url: "https://example-server.modelcontextprotocol.io/sse",
        name: "example-mcp",
        authorization_token: "YOUR_TOKEN"
      }
    ],
    tools: [
      {
        type: "mcp_toolset",
        mcp_server_name: "example-mcp"
      }
    ],
    betas: ["mcp-client-2025-11-20"]
  )

  puts response
  ```

  ```rust Rust
  use anthropic::{
      Client,
      types::{
          beta::{
              AnthropicBeta,
              messages::{
                  BetaMcpToolset, BetaMessageParam, BetaRequestMcpServerUrlDefinition,
                  MessageCreateParams,
              },
          },
          messages::Model,
      },
  };

  #[tokio::main]
  async fn main() -> anthropic::Result<()> {
      let client = Client::from_env()?;

      let server = BetaRequestMcpServerUrlDefinition::builder()
          .name("example-mcp")
          .url("https://example-server.modelcontextprotocol.io/sse")
          .authorization_token("YOUR_TOKEN")
          .build();
      let question = BetaMessageParam::user("What tools do you have available?");
      let params = MessageCreateParams::builder()
          .model(Model::ClaudeOpus5_6)
          .max_tokens(1000)
          .messages([question])
          .add_mcp_server(server)
          .add_tool(BetaMcpToolset::new("example-mcp"))
          .add_beta(AnthropicBeta::McpClient2025_11_20)
          .build();
      let response = client.beta().messages().create(params).await?;
      println!("{response:#?}");
      Ok(())
  }
  ```
</CodeGroup>

## MCP server configuration

Each MCP server in the `mcp_servers` array defines the connection details:

```json
{
  "type": "url",
  "url": "https://example-server.modelcontextprotocol.io/sse",
  "name": "example-mcp",
  "authorization_token": "YOUR_TOKEN"
}
```

### Field descriptions

| Property | Type | Required | Description |
| ----- | ----- | ----- | ----- |
| `type` | string | Yes | Currently only `url` is supported. |
| `url` | string | Yes | The URL of the MCP server. Must start with `https://`. |
| `name` | string | Yes | A unique identifier for this MCP server. Must be referenced by exactly one [MCP toolset](https://platform.claude.com/docs/en/agents-and-tools/mcp-connector#mcp-toolset-configuration) in the `tools` array. See [Validation rules](https://platform.claude.com/docs/en/agents-and-tools/mcp-connector#validation-rules). |
| `authorization_token` | string | No | OAuth authorization token if required by the MCP server. See [Authentication](https://platform.claude.com/docs/en/agents-and-tools/mcp-connector#authentication) for how to obtain one. |
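
One way to apply these fields, sketched here, is to check the `https://` requirement before sending the request and read the optional token from an environment variable instead of hard-coding it. The helper `server_definition` and its `token_env` parameter are hypothetical:

```python
import os
from typing import Optional


def server_definition(name: str, url: str, token_env: Optional[str] = None) -> dict:
    """Hypothetical helper: build one entry for the `mcp_servers` array."""
    if not url.startswith("https://"):
        raise ValueError(f"MCP server URL must start with https://: {url}")
    server = {"type": "url", "url": url, "name": name}
    if token_env is not None:
        # Raises KeyError if the variable is unset, so a missing token fails early.
        server["authorization_token"] = os.environ[token_env]
    return server


# No token_env: the optional authorization_token field is left out.
server = server_definition(
    "example-mcp", "https://example-server.modelcontextprotocol.io/sse"
)
```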

## MCP toolset configuration

The MCPToolset goes in the `tools` array. It controls which of the MCP server’s tools are enabled and which options apply to them.

### Basic structure

```json
{
  "type": "mcp_toolset",
  "mcp_server_name": "example-mcp",
  "default_config": {
    "enabled": true,
    "defer_loading": false
  },
  "configs": {
    "specific_tool_name": {
      "enabled": true,
      "defer_loading": true
    }
  }
}
```

### Field descriptions

| Property | Type | Required | Description |
| ----- | ----- | ----- | ----- |
| `type` | string | Yes | Must be `mcp_toolset`. |
| `mcp_server_name` | string | Yes | Must match a server name defined in the `mcp_servers` array. |
| `default_config` | object | No | Default configuration applied to all tools in this set. Individual tool configs in `configs` override these defaults. |
| `configs` | object | No | Per-tool configuration overrides. Keys are tool names; values are configuration objects. |
| `cache_control` | object | No | [Prompt caching](https://platform.claude.com/docs/en/build-with-claude/prompt-caching) cache breakpoint configuration for this toolset. |
| `tools` | array | No | A pinned copy of the server’s tool list. For its format and the beta header it needs, see [Pin an MCP server’s tool list](https://platform.claude.com/docs/en/agents-and-tools/mcp-connector#pin-mcp-tool-list). |
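
As a minimal sketch of `cache_control`, this toolset sets a cache breakpoint. It assumes the value takes the same `{"type": "ephemeral"}` shape as other prompt caching breakpoints, so confirm the options on the prompt caching page:

```python
toolset = {
    "type": "mcp_toolset",
    "mcp_server_name": "example-mcp",
    # Assumption: same shape as other prompt caching breakpoints.
    "cache_control": {"type": "ephemeral"},
}
```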

### Tool configuration options

Both `default_config` and each entry in `configs` accept the following fields:

| Property | Type | Default | Description |
| ----- | ----- | ----- | ----- |
| `enabled` | boolean | `true` | Whether this tool is enabled. |
| `defer_loading` | boolean | `false` | If `true`, the tool’s description is not sent to the model initially. Used with the [tool search tool](https://platform.claude.com/docs/en/agents-and-tools/tool-use/tool-search-tool). |

For the full directory of Anthropic-provided tools and optional properties such as `defer_loading`, see the [Tool reference](https://platform.claude.com/docs/en/agents-and-tools/tool-use/tool-reference). To search across large tool sets, see [Tool search tool](https://platform.claude.com/docs/en/agents-and-tools/tool-use/tool-search-tool).

### Configuration merging

Configuration values merge with this precedence (highest to lowest):

1. Tool-specific settings in `configs`
2. Set-level `default_config`
3. System defaults

For example, this toolset sets one default and overrides one tool:

```json
{
  "type": "mcp_toolset",
  "mcp_server_name": "google-calendar-mcp",
  "default_config": {
    "defer_loading": true
  },
  "configs": {
    "search_events": {
      "enabled": false
    }
  }
}
```

The merged configuration is:

* `search_events`: `enabled: false` (from `configs`), `defer_loading: true` (from `default_config`)
* All other tools: `enabled: true` (system default), `defer_loading: true` (from `default_config`)
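
The precedence rules can be sketched as a field-by-field dictionary merge, where later layers override earlier ones. The helper `effective_config` is hypothetical and models the rules above on the client side; it is not the API’s implementation:

```python
# Defaults from the tool configuration options table.
SYSTEM_DEFAULTS = {"enabled": True, "defer_loading": False}


def effective_config(toolset: dict, tool_name: str) -> dict:
    """Hypothetical helper: resolve one tool's settings, lowest layer first."""
    return {
        **SYSTEM_DEFAULTS,
        **toolset.get("default_config", {}),
        **toolset.get("configs", {}).get(tool_name, {}),
    }


toolset = {
    "type": "mcp_toolset",
    "mcp_server_name": "google-calendar-mcp",
    "default_config": {"defer_loading": True},
    "configs": {"search_events": {"enabled": False}},
}

print(effective_config(toolset, "search_events"))
# {'enabled': False, 'defer_loading': True}
print(effective_config(toolset, "list_events"))
# {'enabled': True, 'defer_loading': True}
```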

## Common configuration patterns

### Enable all tools with default configuration

This toolset enables all tools from a server:

```json
{
  "type": "mcp_toolset",
  "mcp_server_name": "google-calendar-mcp"
}
```

### Allowlist: enable only specific tools

Set `enabled: false` as the default, then explicitly enable specific tools:

```json
{
  "type": "mcp_toolset",
  "mcp_server_name": "google-calendar-mcp",
  "default_config": {
    "enabled": false
  },
  "configs": {
    "search_events": {
      "enabled": true
    },
    "create_event": {
      "enabled": true
    }
  }
}
```

### Denylist: disable specific tools

Leave all tools enabled by default, then explicitly disable unwanted tools. Denylist write or destructive tools when you build a read-only assistant, or when you want a human confirmation step before state changes:

```json
{
  "type": "mcp_toolset",
  "mcp_server_name": "google-calendar-mcp",
  "configs": {
    "delete_all_events": {
      "enabled": false
    },
    "share_calendar_publicly": {
      "enabled": false
    }
  }
}
```
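
The two patterns differ when a server adds a tool that neither list names, because that tool falls back to the default. This sketch compares them under the merge rules on this page. The helpers `allowlist`, `denylist`, and `is_enabled`, and the tool name `bulk_delete_events`, are hypothetical:

```python
def allowlist(server: str, names: list[str]) -> dict:
    """Hypothetical helper: disable everything except `names`."""
    return {
        "type": "mcp_toolset",
        "mcp_server_name": server,
        "default_config": {"enabled": False},
        "configs": {name: {"enabled": True} for name in names},
    }


def denylist(server: str, names: list[str]) -> dict:
    """Hypothetical helper: disable only `names`."""
    return {
        "type": "mcp_toolset",
        "mcp_server_name": server,
        "configs": {name: {"enabled": False} for name in names},
    }


def is_enabled(toolset: dict, tool: str) -> bool:
    """Hypothetical helper: configs, then default_config, then True."""
    default = toolset.get("default_config", {}).get("enabled", True)
    return toolset.get("configs", {}).get(tool, {}).get("enabled", default)


allow = allowlist("google-calendar-mcp", ["search_events", "create_event"])
deny = denylist("google-calendar-mcp", ["delete_all_events"])

# A hypothetical tool that the server adds later.
print(is_enabled(allow, "bulk_delete_events"))  # False
print(is_enabled(deny, "bulk_delete_events"))  # True
```

Under these rules, an allowlist keeps new tools off until you name them, while a denylist enables them, so review a denylist when the server’s tools change.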

### Mixed: allowlist with per-tool configuration

Combine allowlisting with custom configuration for each tool:

```json
{
  "type": "mcp_toolset",
  "mcp_server_name": "google-calendar-mcp",
  "default_config": {
    "enabled": false,
    "defer_loading": true
  },
  "configs": {
    "search_events": {
      "enabled": true,
      "defer_loading": false
    },
    "list_events": {
      "enabled": true
    }
  }
}
```

In this example:

* `search_events` is enabled with `defer_loading: false`.
* `list_events` is enabled with `defer_loading: true` (inherited from `default_config`).
* All other tools are disabled.

## Validation rules

The API enforces these validation rules:

* **Server must exist:** The `mcp_server_name` in an MCPToolset must match a server defined in the `mcp_servers` array.
* **Server must have one toolset:** Every MCP server defined in `mcp_servers` must be referenced by exactly one MCPToolset.
* **Unknown tool names are allowed:** The API accepts a tool name in `configs` that doesn’t exist on the MCP server, because a server’s tools can change.
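
You can catch violations of the first two rules before sending a request. The following sketch uses a hypothetical helper, `check_mcp_request`, whose messages are its own and don’t mirror the API’s error text:

```python
from collections import Counter


def check_mcp_request(request: dict) -> list[str]:
    """Hypothetical preflight check for server and toolset pairing."""
    names = {server["name"] for server in request.get("mcp_servers", [])}
    # Count how many toolsets reference each server name.
    refs = Counter(
        tool["mcp_server_name"]
        for tool in request.get("tools", [])
        if tool.get("type") == "mcp_toolset"
    )
    # Rule 1: every referenced server must be defined.
    problems = [
        f"toolset references undefined server {name!r}"
        for name in refs
        if name not in names
    ]
    # Rule 2: every defined server must have exactly one toolset.
    problems += [
        f"server {name!r} has {refs[name]} toolsets, expected 1"
        for name in sorted(names)
        if refs[name] != 1
    ]
    return problems


# The toolset misspells the server name, which breaks both rules.
request = {
    "mcp_servers": [
        {
            "type": "url",
            "url": "https://example-server.modelcontextprotocol.io/sse",
            "name": "example-mcp",
        }
    ],
    "tools": [{"type": "mcp_toolset", "mcp_server_name": "example_mcp"}],
}
for problem in check_mcp_request(request):
    print(problem)
```

The check ignores the keys in `configs` because the API accepts unknown tool names there.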

On Claude Opus 5.6 and Claude Sonnet 5.6, the API also checks server names, including those in `mcp_tool_use` blocks that you send back. It rejects a name that is empty, is too long, or contains an unsupported character, such as the colon in `localhost:8080`. The 400 response has the [error code](https://platform.claude.com/docs/en/api/errors#error-codes) `mcp_server_name_invalid`, and its message gives the limits.

To avoid the error, use a short name made of ASCII letters, digits, hyphens, and underscores, such as `example-mcp`. To rename a server in a running conversation, follow the [Claude Opus 5.6 migration guide](https://platform.claude.com/docs/en/models/opus-5-6/migration-guide#mcp-server-names) or the [Claude Sonnet 5.6 migration guide](https://platform.claude.com/docs/en/models/sonnet-5-6/migration-guide#mcp-server-names).
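
If you derive names from hostnames or user input, a sketch like this one can restrict them to those characters before a conversation starts. The helper `safe_server_name` is hypothetical and doesn’t check length; the API’s error message gives the limits:

```python
import re


def safe_server_name(raw: str) -> str:
    """Hypothetical helper: keep ASCII letters, digits, hyphens, underscores."""
    # Replace each run of other characters with one hyphen, then trim.
    name = re.sub(r"[^A-Za-z0-9_-]+", "-", raw).strip("-")
    if not name:
        raise ValueError(f"no usable characters in server name: {raw!r}")
    return name


print(safe_server_name("localhost:8080"))  # localhost-8080
```

Two different inputs can map to the same name, so check that the results are still unique.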

## Response content types

When Claude uses MCP tools, the response includes these content block types:

### MCP tool use block

```json
{
  "type": "mcp_tool_use",
  "id": "mcptoolu_014Q35RayjACSWkSj4X2yov1",
  "name": "echo",
  "server_name": "example-mcp",
  "input": { "param1": "value1", "param2": "value2" }
}
```

### MCP tool result block

```json
{
  "type": "mcp_tool_result",
  "tool_use_id": "mcptoolu_014Q35RayjACSWkSj4X2yov1",
  "is_error": false,
  "content": [
    {
      "type": "text",
      "text": "Hello"
    }
  ]
}
```

The block’s `content` holds `text` blocks and, when you [get images from MCP tools](https://platform.claude.com/docs/en/agents-and-tools/mcp-connector#mcp-tool-images), `image` blocks.
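
A result’s `tool_use_id` matches the `id` of the call that produced it. This sketch pairs the two block types, for example to log what Claude called. It assumes the content blocks are plain dictionaries parsed from the JSON response, and the helper `summarize_mcp_calls` is hypothetical:

```python
def summarize_mcp_calls(content: list[dict]) -> list[dict]:
    """Hypothetical helper: pair each MCP tool call with its result."""
    results = {
        block["tool_use_id"]: block
        for block in content
        if block["type"] == "mcp_tool_result"
    }
    calls = []
    for block in content:
        if block["type"] != "mcp_tool_use":
            continue
        result = results.get(block["id"], {})  # Empty if there is no result.
        calls.append(
            {
                "server": block["server_name"],
                "tool": block["name"],
                "is_error": result.get("is_error"),
                # Keep text blocks only; image blocks are skipped.
                "text": "".join(
                    part["text"]
                    for part in result.get("content", [])
                    if part["type"] == "text"
                ),
            }
        )
    return calls


content = [
    {
        "type": "mcp_tool_use",
        "id": "mcptoolu_014Q35RayjACSWkSj4X2yov1",
        "name": "echo",
        "server_name": "example-mcp",
        "input": {"param1": "value1", "param2": "value2"},
    },
    {
        "type": "mcp_tool_result",
        "tool_use_id": "mcptoolu_014Q35RayjACSWkSj4X2yov1",
        "is_error": False,
        "content": [{"type": "text", "text": "Hello"}],
    },
]
print(summarize_mcp_calls(content))
```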

## Choose an MCP beta header

You turn on a beta feature with a [beta header](https://platform.claude.com/docs/en/api/beta-headers): send the beta’s name in the request’s `anthropic-beta` HTTP header. To use several beta features in one request, separate their names with commas.

The MCP connector’s beta headers start with `mcp-client`, and each turns on a different version of the connector. Choose one MCP beta header that [your platform accepts](https://platform.claude.com/docs/en/agents-and-tools/mcp-connector#feature-availability), and send it along with any beta headers you need for other features:

| Beta header | [Pinned tool lists](https://platform.claude.com/docs/en/agents-and-tools/mcp-connector#pin-mcp-tool-list) | [Images from tools](https://platform.claude.com/docs/en/agents-and-tools/mcp-connector#mcp-tool-images) |
| ----- | ----- | ----- |
| `mcp-client-2026-11-21` | Yes | Yes, except [images the API leaves out](https://platform.claude.com/docs/en/agents-and-tools/mcp-connector#handle-images-that-the-api-leaves-out) |
| `mcp-client-2026-09-15` | Yes | No |
| `mcp-client-2025-11-20` | No | No |

A request that combines `mcp-client-2026-11-21` with another `mcp-client` header returns a 400 error.
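
The table can be sketched as a small selection function plus a guard that allows only one `mcp-client` name in the header. The helpers `choose_mcp_beta` and `beta_header`, and the name `other-beta-name`, are hypothetical. The sketch picks the oldest header that covers the features you need and assumes your platform accepts it:

```python
def choose_mcp_beta(pinned_tools: bool = False, images: bool = False) -> str:
    """Hypothetical helper: pick the oldest header with the needed features."""
    if images:
        return "mcp-client-2026-11-21"
    if pinned_tools:
        return "mcp-client-2026-09-15"
    return "mcp-client-2025-11-20"


def beta_header(*names: str) -> str:
    """Hypothetical helper: build the `anthropic-beta` header value."""
    if sum(name.startswith("mcp-client") for name in names) != 1:
        raise ValueError("send exactly one mcp-client beta header")
    return ",".join(names)


# "other-beta-name" is a placeholder for any other beta you use.
print(beta_header(choose_mcp_beta(images=True), "other-beta-name"))
# mcp-client-2026-11-21,other-beta-name
```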

## Pin an MCP server’s tool list (beta)

An MCP server can change its tools at any time. With the `mcp-client-2026-09-15` or `mcp-client-2026-11-21` beta header, the API records the tool list each server returns, and you can pin that list. That way, a change to a server’s tools doesn’t change what Claude receives partway through a conversation. If an unpinned list changes, the next request can fail the [prefix check on thinking blocks](https://platform.claude.com/docs/en/build-with-claude/preserved-thinking/prefix-checks) and get a 400 error.

Send only [one MCP beta header](https://platform.claude.com/docs/en/agents-and-tools/mcp-connector#mcp-beta-headers) that your platform accepts.

When the API asks MCP servers for their tools while producing a response, the response starts with one `mcp_tool_listing` block for each server it asked:

```json
{
  "type": "mcp_tool_listing",
  "mcp_server_name": "example-mcp",
  "tools": [
    {
      "name": "echo",
      "description": "Returns the text it receives.",
      "input_schema": {
        "type": "object",
        "properties": { "text": { "type": "string" } },
        "required": ["text"]
      }
    }
  ]
}
```

When you read the response, check each block’s `type` instead of reading `content[0]`.

To continue the conversation, send the assistant message back unchanged and keep sending the same beta header. The API then uses the recorded list instead of asking the server again.
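
A minimal sketch of both steps follows: it reads the reply by block `type` and carries the full assistant content, including the listing block, into the next turn. It assumes the content blocks are plain dictionaries parsed from the JSON response. The helpers `reply_text` and `next_messages` and the sample content are hypothetical:

```python
def reply_text(content: list[dict]) -> str:
    """Hypothetical helper: join the text blocks and skip other block types."""
    return "".join(block["text"] for block in content if block["type"] == "text")


def next_messages(messages: list[dict], content: list[dict], text: str) -> list[dict]:
    """Hypothetical helper: append the assistant turn and a new user turn."""
    return [
        *messages,
        # Send the content back unchanged; don't filter out the listing block.
        {"role": "assistant", "content": content},
        {"role": "user", "content": text},
    ]


messages = [{"role": "user", "content": "What tools do you have available?"}]
# Illustrative response content; the tool list is left empty for brevity.
content = [
    {"type": "mcp_tool_listing", "mcp_server_name": "example-mcp", "tools": []},
    {"type": "text", "text": "Here are my tools."},
]

print(reply_text(content))  # Here are my tools.
messages = next_messages(messages, content, "Echo the word hello.")
```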

To pin a list yourself, copy a block’s `tools` into the `tools` field of that server’s MCPToolset. The API then doesn’t ask the server for its tools, and the toolset’s tools are exactly those entries, with `default_config` and `configs` applied:

```json
{
  "type": "mcp_toolset",
  "mcp_server_name": "example-mcp",
  "tools": [
    {
      "name": "echo",
      "description": "Returns the text it receives.",
      "input_schema": {
        "type": "object",
        "properties": { "text": { "type": "string" } },
        "required": ["text"]
      }
    }
  ]
}
```

Each entry in `tools` holds the tool’s `name` as the server lists it (without the server name), its `description`, and its `input_schema`.
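
When a request uses several servers, match each listing block to its toolset by `mcp_server_name`. This sketch does that with a hypothetical helper, `pin_toolsets`, and assumes the content blocks are plain dictionaries parsed from the JSON response. The `other-mcp` server is also hypothetical:

```python
def pin_toolsets(tools: list[dict], content: list[dict]) -> list[dict]:
    """Hypothetical helper: copy each listing into the matching toolset."""
    listings = {
        block["mcp_server_name"]: block["tools"]
        for block in content
        if block["type"] == "mcp_tool_listing"
    }
    pinned = []
    for tool in tools:
        name = tool.get("mcp_server_name")
        if tool.get("type") == "mcp_toolset" and name in listings:
            # Build a new dict, keeping default_config and configs if present.
            tool = {**tool, "tools": listings[name]}
        pinned.append(tool)
    return pinned


echo = {
    "name": "echo",
    "description": "Returns the text it receives.",
    "input_schema": {
        "type": "object",
        "properties": {"text": {"type": "string"}},
        "required": ["text"],
    },
}
tools = [
    {"type": "mcp_toolset", "mcp_server_name": "example-mcp"},
    {"type": "mcp_toolset", "mcp_server_name": "other-mcp"},  # hypothetical
]
content = [
    {"type": "mcp_tool_listing", "mcp_server_name": "example-mcp", "tools": [echo]}
]

# Only example-mcp is pinned; other-mcp has no listing and is left as is.
pinned_tools = pin_toolsets(tools, content)
```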

The following example sends one request with an unpinned toolset, copies the returned list into the toolset’s `tools` field, and sends the request again. The second response has no `mcp_tool_listing` block, because the API doesn’t ask the server:

<CodeGroup>
  ```bash cURL
  # First request: the toolset is not pinned, so the API asks the server for
  # its tools and the response starts with an mcp_tool_listing block.
  curl https://api.anthropic.com/v1/messages \
    -H "content-type: application/json" \
    -H "x-api-key: $ANTHROPIC_API_KEY" \
    -H "anthropic-version: 2026-10-21" \
    -H "anthropic-beta: mcp-client-2026-09-15" \
    -d '{
      "model": "claude-opus-5-6",
      "max_tokens": 1024,
      "mcp_servers": [
        {
          "type": "url",
          "url": "https://example-server.modelcontextprotocol.io/sse",
          "name": "example-mcp",
          "authorization_token": "YOUR_TOKEN"
        }
      ],
      "tools": [
        {
          "type": "mcp_toolset",
          "mcp_server_name": "example-mcp"
        }
      ],
      "messages": [
        {
          "role": "user",
          "content": "What tools do you have available?"
        }
      ]
    }'

  # Pin the list: replace the tools in this toolset with the tools from that block.
  # The API uses exactly these entries and does not ask the server for its tools
  # again, so the response has no mcp_tool_listing block.
  curl https://api.anthropic.com/v1/messages \
    -H "content-type: application/json" \
    -H "x-api-key: $ANTHROPIC_API_KEY" \
    -H "anthropic-version: 2026-10-21" \
    -H "anthropic-beta: mcp-client-2026-09-15" \
    -d '{
      "model": "claude-opus-5-6",
      "max_tokens": 1024,
      "mcp_servers": [
        {
          "type": "url",
          "url": "https://example-server.modelcontextprotocol.io/sse",
          "name": "example-mcp",
          "authorization_token": "YOUR_TOKEN"
        }
      ],
      "tools": [
        {
          "type": "mcp_toolset",
          "mcp_server_name": "example-mcp",
          "tools": [
            {
              "name": "echo",
              "description": "Returns the text it receives.",
              "input_schema": {
                "type": "object",
                "properties": { "text": { "type": "string" } },
                "required": ["text"]
              }
            }
          ]
        }
      ],
      "messages": [
        {
          "role": "user",
          "content": "What tools do you have available?"
        }
      ]
    }'
  ```

  ```bash CLI
  # First request: the toolset is not pinned, so the API asks the server for
  # its tools and the response starts with an mcp_tool_listing block.
  ant beta:messages create --beta mcp-client-2026-09-15 <<'YAML'
  model: claude-opus-5-6
  max_tokens: 1024
  mcp_servers:
    - type: url
      url: https://example-server.modelcontextprotocol.io/sse
      name: example-mcp
      authorization_token: YOUR_TOKEN
  tools:
    - type: mcp_toolset
      mcp_server_name: example-mcp
  messages:
    - role: user
      content: What tools do you have available?
  YAML

  # Pin the list: replace the tools in this toolset with the tools from that block.
  # The API uses exactly these entries and does not ask the server for its tools
  # again, so the response has no mcp_tool_listing block.
  ant beta:messages create --beta mcp-client-2026-09-15 <<'YAML'
  model: claude-opus-5-6
  max_tokens: 1024
  mcp_servers:
    - type: url
      url: https://example-server.modelcontextprotocol.io/sse
      name: example-mcp
      authorization_token: YOUR_TOKEN
  tools:
    - type: mcp_toolset
      mcp_server_name: example-mcp
      tools:
        - name: echo
          description: Returns the text it receives.
          input_schema:
            type: object
            properties:
              text:
                type: string
            required:
              - text
  messages:
    - role: user
      content: What tools do you have available?
  YAML
  ```

  ```python Python
  import anthropic
  from anthropic.types.beta import (
      BetaMessageParam,
      BetaRequestMCPServerURLDefinitionParam,
  )

  client = anthropic.Anthropic()

  mcp_servers: list[BetaRequestMCPServerURLDefinitionParam] = [
      {
          "type": "url",
          "url": "https://example-server.modelcontextprotocol.io/sse",
          "name": "example-mcp",
          "authorization_token": "YOUR_TOKEN",
      },
  ]
  messages: list[BetaMessageParam] = [
      {"role": "user", "content": "What tools do you have available?"},
  ]

  # First request: the toolset isn't pinned, so the API asks the server for
  # its tools and the response starts with an mcp_tool_listing block.
  first = client.beta.messages.create(
      model="claude-opus-5-6",
      max_tokens=1024,
      betas=["mcp-client-2026-09-15"],
      mcp_servers=mcp_servers,
      tools=[{"type": "mcp_toolset", "mcp_server_name": "example-mcp"}],
      messages=messages,
  )

  listing = next(block for block in first.content if block.type == "mcp_tool_listing")
  print([tool.name for tool in listing.tools])

  # Pin the list: copy the block's tools into the toolset. The API uses
  # exactly these entries and doesn't ask the server again.
  second = client.beta.messages.create(
      model="claude-opus-5-6",
      max_tokens=1024,
      betas=["mcp-client-2026-09-15"],
      mcp_servers=mcp_servers,
      tools=[
          {
              "type": "mcp_toolset",
              "mcp_server_name": "example-mcp",
              "tools": [
                  {
                      "name": tool.name,
                      "description": tool.description,
                      "input_schema": tool.input_schema,
                  }
                  for tool in listing.tools
              ],
          },
      ],
      messages=messages,
  )

  # With a pinned toolset, the response has no mcp_tool_listing block.
  print([block.type for block in second.content])
  ```

  ```typescript TypeScript
  import Anthropic from "@anthropic-ai/sdk";

  const client = new Anthropic();

  const mcpServers: Anthropic.Beta.BetaRequestMCPServerURLDefinition[] = [
    {
      type: "url",
      url: "https://example-server.modelcontextprotocol.io/sse",
      name: "example-mcp",
      authorization_token: "YOUR_TOKEN"
    }
  ];
  const messages: Anthropic.Beta.BetaMessageParam[] = [
    { role: "user", content: "What tools do you have available?" }
  ];

  // First request: the toolset isn't pinned, so the API asks the server for
  // its tools and the response starts with an mcp_tool_listing block.
  const first = await client.beta.messages.create({
    model: "claude-opus-5-6",
    max_tokens: 1024,
    betas: ["mcp-client-2026-09-15"],
    mcp_servers: mcpServers,
    tools: [{ type: "mcp_toolset", mcp_server_name: "example-mcp" }],
    messages
  });

  const listing = first.content.find((block) => block.type === "mcp_tool_listing");
  if (!listing) {
    throw new Error("The response has no mcp_tool_listing block.");
  }
  console.log(listing.tools.map((tool) => tool.name));

  // Pin the list: copy the block's tools into the toolset. The API uses
  // exactly these entries and doesn't ask the server again.
  const second = await client.beta.messages.create({
    model: "claude-opus-5-6",
    max_tokens: 1024,
    betas: ["mcp-client-2026-09-15"],
    mcp_servers: mcpServers,
    tools: [
      {
        type: "mcp_toolset",
        mcp_server_name: "example-mcp",
        tools: listing.tools
      }
    ],
    messages
  });

  // With a pinned toolset, the response has no mcp_tool_listing block.
  console.log(second.content.map((block) => block.type));
  ```

  ```csharp C#
  using Anthropic;
  using Anthropic.Models.Beta;
  using Anthropic.Models.Beta.Messages;
  using Messages = Anthropic.Models.Messages;

  AnthropicClient client = new();

  List<BetaRequestMcpServerUrlDefinition> mcpServers =
  [
      new()
      {
          Url = "https://example-server.modelcontextprotocol.io/sse",
          Name = "example-mcp",
          AuthorizationToken = "YOUR_TOKEN",
      },
  ];
  List<BetaMessageParam> messages =
  [
      new BetaUserMessageParam { Content = "What tools do you have available?" },
  ];

  // First request: the toolset isn't pinned, so the API asks the server for
  // its tools and the response starts with an mcp_tool_listing block.
  var first = await client.Beta.Messages.Create(new MessageCreateParams
  {
      Model = Messages::Model.ClaudeOpus5_6,
      MaxTokens = 1024,
      Betas = [AnthropicBeta.McpClient2026_09_15],
      McpServers = mcpServers,
      Tools = [new BetaMcpToolset("example-mcp")],
      Messages = messages,
  });

  var listing = first.Content
      .Select(block => block.Value)
      .OfType<BetaMcpToolListingBlock>()
      .First();
  Console.WriteLine(string.Join(", ", listing.Tools.Select(tool => tool.Name)));

  // Pin the list: copy the block's tools into the toolset. The API uses
  // exactly these entries and doesn't ask the server again.
  var second = await client.Beta.Messages.Create(new MessageCreateParams
  {
      Model = Messages::Model.ClaudeOpus5_6,
      MaxTokens = 1024,
      Betas = [AnthropicBeta.McpClient2026_09_15],
      McpServers = mcpServers,
      Tools =
      [
          new BetaMcpToolset("example-mcp")
          {
              Tools =
              [
                  .. listing.Tools.Select(tool => new BetaMcpToolParam
                  {
                      Name = tool.Name,
                      Description = tool.Description,
                      InputSchema = tool.InputSchema,
                  }),
              ],
          },
      ],
      Messages = messages,
  });

  // With a pinned toolset, the response has no mcp_tool_listing block.
  Console.WriteLine(string.Join(", ", second.Content.Select(block => block.Type.Raw())));
  ```

  ```go Go
  client := anthropic.NewClient()

  mcpServers := []anthropic.BetaRequestMCPServerURLDefinitionParam{
  	{
  		URL:                "https://example-server.modelcontextprotocol.io/sse",
  		Name:               "example-mcp",
  		AuthorizationToken: anthropic.String("YOUR_TOKEN"),
  	},
  }
  messages := []anthropic.BetaMessageParam{
  	anthropic.NewBetaUserMessage(anthropic.NewBetaTextBlock("What tools do you have available?")),
  }

  // First request: the toolset isn't pinned, so the API asks the server for
  // its tools and the response starts with an mcp_tool_listing block.
  first, err := client.Beta.Messages.New(context.TODO(), anthropic.BetaMessageNewParams{
  	Model:      anthropic.ModelClaudeOpus5_6,
  	MaxTokens:  1024,
  	Betas:      []anthropic.AnthropicBeta{anthropic.AnthropicBetaMCPClient2026_09_15},
  	MCPServers: mcpServers,
  	Tools: []anthropic.BetaToolUnionParam{
  		{OfMCPToolset: &anthropic.BetaMCPToolsetParam{MCPServerName: "example-mcp"}},
  	},
  	Messages: messages,
  })
  if err != nil {
  	log.Fatal(err)
  }

  var listing anthropic.BetaMCPToolListingBlock
  found := false
  for _, block := range first.Content {
  	if listingBlock, ok := block.AsAny().(anthropic.BetaMCPToolListingBlock); ok {
  		listing = listingBlock
  		found = true
  		break
  	}
  }
  if !found {
  	log.Fatal("the response has no mcp_tool_listing block")
  }

  // Pin the list: copy the block's tools into the toolset. The API uses
  // exactly these entries and doesn't ask the server again.
  var toolNames []string
  var pinnedTools []anthropic.BetaMCPToolParam
  for _, tool := range listing.Tools {
  	toolNames = append(toolNames, tool.Name)
  	pinnedTools = append(pinnedTools, anthropic.BetaMCPToolParam{
  		Name:        tool.Name,
  		Description: anthropic.String(tool.Description),
  		InputSchema: tool.InputSchema,
  	})
  }
  fmt.Println(toolNames)

  second, err := client.Beta.Messages.New(context.TODO(), anthropic.BetaMessageNewParams{
  	Model:      anthropic.ModelClaudeOpus5_6,
  	MaxTokens:  1024,
  	Betas:      []anthropic.AnthropicBeta{anthropic.AnthropicBetaMCPClient2026_09_15},
  	MCPServers: mcpServers,
  	Tools: []anthropic.BetaToolUnionParam{
  		{OfMCPToolset: &anthropic.BetaMCPToolsetParam{
  			MCPServerName: "example-mcp",
  			Tools:         pinnedTools,
  		}},
  	},
  	Messages: messages,
  })
  if err != nil {
  	log.Fatal(err)
  }

  // With a pinned toolset, the response has no mcp_tool_listing block.
  var blockTypes []string
  for _, block := range second.Content {
  	blockTypes = append(blockTypes, block.Type)
  }
  fmt.Println(blockTypes)
  ```

  ```java Java
  import com.anthropic.models.beta.AnthropicBeta;
  import com.anthropic.models.beta.messages.BetaMcpTool;
  import com.anthropic.models.beta.messages.BetaMcpToolListingBlock;
  import com.anthropic.models.beta.messages.BetaMcpToolset;
  import com.anthropic.models.beta.messages.BetaMessage;
  import com.anthropic.models.beta.messages.BetaRequestMcpServerUrlDefinition;
  import com.anthropic.models.beta.messages.MessageCreateParams;
  // ...

  void main() {
      AnthropicClient client = AnthropicOkHttpClient.fromEnv();

      BetaRequestMcpServerUrlDefinition mcpServer = BetaRequestMcpServerUrlDefinition.builder()
          .url("https://example-server.modelcontextprotocol.io/sse")
          .name("example-mcp")
          .authorizationToken("YOUR_TOKEN")
          .build();

      // First request: the toolset isn't pinned, so the API asks the server for
      // its tools and the response starts with an mcp_tool_listing block.
      BetaMessage first = client.beta().messages().create(MessageCreateParams.builder()
          .model(Model.CLAUDE_OPUS_5_6)
          .maxTokens(1024)
          .addBeta(AnthropicBeta.MCP_CLIENT_2026_09_15)
          .addMcpServer(mcpServer)
          .addTool(BetaMcpToolset.builder()
              .mcpServerName("example-mcp")
              .build())
          .addUserMessage("What tools do you have available?")
          .build());

      BetaMcpToolListingBlock listing = first.content().stream()
          .flatMap(block -> block.mcpToolListing().stream())
          .findFirst()
          .orElseThrow();
      IO.println(listing.tools().stream().map(BetaMcpTool::name).toList());

      // Pin the list: copy the block's tools into the toolset. The API uses
      // exactly these entries and doesn't ask the server again.
      BetaMessage second = client.beta().messages().create(MessageCreateParams.builder()
          .model(Model.CLAUDE_OPUS_5_6)
          .maxTokens(1024)
          .addBeta(AnthropicBeta.MCP_CLIENT_2026_09_15)
          .addMcpServer(mcpServer)
          .addTool(BetaMcpToolset.builder()
              .mcpServerName("example-mcp")
              .tools(listing.tools().stream().map(BetaMcpTool::toParam).toList())
              .build())
          .addUserMessage("What tools do you have available?")
          .build());

      // With a pinned toolset, the response has no mcp_tool_listing block.
      IO.println(second.content().stream()
          .map(block -> block.type().asString())
          .toList());
  }
  ```

  ```php PHP
  use Anthropic\Beta\AnthropicBeta;
  use Anthropic\Beta\Messages\BetaMCPTool;
  use Anthropic\Beta\Messages\BetaMCPToolListingBlock;
  // ...

  $client = new Client();

  $mcpServers = [
      [
          'type' => 'url',
          'url' => 'https://example-server.modelcontextprotocol.io/sse',
          'name' => 'example-mcp',
          'authorization_token' => 'YOUR_TOKEN',
      ],
  ];
  $messages = [['role' => 'user', 'content' => 'What tools do you have available?']];

  // First request: the toolset isn't pinned, so the API asks the server for
  // its tools and the response starts with an mcp_tool_listing block.
  $first = $client->beta->messages->create(
      model: Model::CLAUDE_OPUS_5_6,
      maxTokens: 1024,
      betas: [AnthropicBeta::MCP_CLIENT_2026_09_15],
      mcpServers: $mcpServers,
      tools: [['type' => 'mcp_toolset', 'mcp_server_name' => 'example-mcp']],
      messages: $messages,
  );

  // array_find() requires PHP 8.4 or later.
  $listing = array_find($first->content, fn ($block) => $block instanceof BetaMCPToolListingBlock);
  echo json_encode(array_map(fn (BetaMCPTool $tool) => $tool->name, $listing->tools)), PHP_EOL;

  // Pin the list: copy the block's tools into the toolset. The API uses
  // exactly these entries and doesn't ask the server again.
  $second = $client->beta->messages->create(
      model: Model::CLAUDE_OPUS_5_6,
      maxTokens: 1024,
      betas: [AnthropicBeta::MCP_CLIENT_2026_09_15],
      mcpServers: $mcpServers,
      tools: [
          [
              'type' => 'mcp_toolset',
              'mcp_server_name' => 'example-mcp',
              'tools' => array_map(
                  fn (BetaMCPTool $tool) => [
                      'name' => $tool->name,
                      'description' => $tool->description,
                      'input_schema' => $tool->inputSchema,
                  ],
                  $listing->tools,
              ),
          ],
      ],
      messages: $messages,
  );

  // With a pinned toolset, the response has no mcp_tool_listing block.
  echo json_encode(array_map(fn ($block) => $block->type, $second->content)), PHP_EOL;
  ```

  ```ruby Ruby
  require "anthropic"

  client = Anthropic::Client.new

  mcp_servers = [
    {
      type: "url",
      url: "https://example-server.modelcontextprotocol.io/sse",
      name: "example-mcp",
      authorization_token: "YOUR_TOKEN"
    }
  ]
  messages = [{ role: "user", content: "What tools do you have available?" }]

  # First request: the toolset isn't pinned, so the API asks the server for
  # its tools and the response starts with an mcp_tool_listing block.
  first = client.beta.messages.create(
    model: Anthropic::Model::CLAUDE_OPUS_5_6,
    max_tokens: 1024,
    betas: [Anthropic::AnthropicBeta::MCP_CLIENT_2026_09_15],
    mcp_servers:,
    tools: [{ type: "mcp_toolset", mcp_server_name: "example-mcp" }],
    messages:
  )

  # The implicit block parameter `it` requires Ruby 3.4 or later.
  listing = first.content.find { it.is_a?(Anthropic::Beta::BetaMCPToolListingBlock) }
  puts listing.tools.map(&:name).inspect

  # Pin the list: copy the block's tools into the toolset. The API uses
  # exactly these entries and doesn't ask the server again.
  second = client.beta.messages.create(
    model: Anthropic::Model::CLAUDE_OPUS_5_6,
    max_tokens: 1024,
    betas: [Anthropic::AnthropicBeta::MCP_CLIENT_2026_09_15],
    mcp_servers:,
    tools: [
      {
        type: "mcp_toolset",
        mcp_server_name: "example-mcp",
        tools: listing.tools.map(&:to_h)
      }
    ],
    messages:
  )

  # With a pinned toolset, the response has no mcp_tool_listing block.
  puts second.content.map(&:type).inspect
  ```

  ```rust Rust
  use anthropic::{
      Client,
      types::{
          beta::{
              AnthropicBeta,
              messages::{
                  BetaContentBlock, BetaMcpToolParam, BetaMcpToolset, BetaMessageParam,
                  BetaRequestMcpServerUrlDefinition, MessageCreateParams,
              },
          },
          messages::Model,
      },
  };

  #[tokio::main]
  async fn main() -> anyhow::Result<()> {
      let client = Client::from_env()?;

      let server = BetaRequestMcpServerUrlDefinition::builder()
          .name("example-mcp")
          .url("https://example-server.modelcontextprotocol.io/sse")
          .authorization_token("YOUR_TOKEN")
          .build();
      let question = BetaMessageParam::user("What tools do you have available?");
      let params = MessageCreateParams::builder()
          .model(Model::ClaudeOpus5_6)
          .max_tokens(1024)
          .messages([question])
          .add_beta(AnthropicBeta::McpClient2026_09_15)
          .add_mcp_server(server)
          .add_tool(BetaMcpToolset::new("example-mcp"))
          .build();

      // First request: the toolset isn't pinned, so the API asks the server for
      // its tools and the response starts with an mcp_tool_listing block.
      let first = client.beta().messages().create(&params).await?;

      let Some(BetaContentBlock::McpToolListing(listing)) = first.content.into_iter().next() else {
          anyhow::bail!("The response has no mcp_tool_listing block");
      };
      let names: Vec<_> = listing.tools.iter().map(|tool| &tool.name).collect();
      println!("{names:?}");

      // Pin the list: copy the block's tools into the toolset. The API uses
      // exactly these entries and doesn't ask the server again.
      let tools: Vec<_> = listing
          .tools
          .into_iter()
          .map(BetaMcpToolParam::from)
          .collect();
      let params = params.tools([BetaMcpToolset::new("example-mcp").tools(tools)]);
      let second = client.beta().messages().create(params).await?;

      // With a pinned toolset, the response has no mcp_tool_listing block.
      let kinds: Vec<_> = second.content.iter().map(|block| block.kind()).collect();
      println!("{kinds:?}");
      Ok(())
  }
  ```
</CodeGroup>

If you also send the `inline-tools-2026-09-15` beta header, you can add an MCP server partway through a conversation. See [Add an MCP server mid-conversation](https://platform.claude.com/docs/en/build-with-claude/mid-conversation-system-messages#add-an-mcp-server-mid-conversation-beta).
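
The following minimal sketch shows one way to send both betas on a raw HTTP request. It assumes that multiple beta names go in a single comma-separated `anthropic-beta` header and pairs the inline tools beta with the `mcp-client-2026-09-15` header used in the preceding examples. The `beta_header` helper is hypothetical.

```python
def beta_header(*betas: str) -> dict[str, str]:
    """Hypothetical helper: build one header that turns on several betas."""
    # Assumption: beta names are joined with commas in a single header value.
    return {"anthropic-beta": ",".join(betas)}


headers = beta_header("mcp-client-2026-09-15", "inline-tools-2026-09-15")
print(headers["anthropic-beta"])
# mcp-client-2026-09-15,inline-tools-2026-09-15
```

With an SDK, list both names in `betas` instead of building the header yourself.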

## Get images from MCP tools (beta)

Some MCP tools return images, such as charts or screenshots. To get them, send `mcp-client-2026-11-21` as your only [MCP beta header](https://platform.claude.com/docs/en/agents-and-tools/mcp-connector#mcp-beta-headers). Claude receives each image and the response includes it, unless [the API leaves it out](https://platform.claude.com/docs/en/agents-and-tools/mcp-connector#handle-images-that-the-api-leaves-out).

<Warning>
  An image from an MCP server reaches Claude before your code can inspect it, and it can contain text meant to steer Claude. Connect only servers you trust, and see [Indirect prompt injection](https://platform.claude.com/docs/en/test-and-evaluate/strengthen-guardrails/mitigate-jailbreaks#indirect-prompt-injection).
</Warning>

This request asks for a chart. Replace the URL and token with those of an MCP server that can draw one:

<CodeGroup>
  ```bash cURL
  curl https://api.anthropic.com/v1/messages \
    -H "Content-Type: application/json" \
    -H "X-API-Key: $ANTHROPIC_API_KEY" \
    -H "anthropic-version: 2026-10-21" \
    -H "anthropic-beta: mcp-client-2026-11-21" \
    -d @- <<'JSON'
  {
    "model": "claude-opus-5-6",
    "max_tokens": 4096,
    "messages": [{"role": "user", "content": "Chart our revenue by quarter."}],
    "mcp_servers": [
      {
        "type": "url",
        "url": "https://example-server.modelcontextprotocol.io/sse",
        "name": "example-mcp",
        "authorization_token": "YOUR_TOKEN"
      }
    ],
    "tools": [
      {
        "type": "mcp_toolset",
        "mcp_server_name": "example-mcp"
      }
    ]
  }
  JSON
  ```

  ```bash CLI
  ant beta:messages create --beta mcp-client-2026-11-21 <<'YAML'
  model: claude-opus-5-6
  max_tokens: 4096
  messages:
    - role: user
      content: Chart our revenue by quarter.
  mcp_servers:
    - type: url
      url: https://example-server.modelcontextprotocol.io/sse
      name: example-mcp
      authorization_token: YOUR_TOKEN
  tools:
    - type: mcp_toolset
      mcp_server_name: example-mcp
  YAML
  ```

  ```python Python
  import anthropic

  client = anthropic.Anthropic()

  response = client.beta.messages.create(
      model="claude-opus-5-6",
      max_tokens=4096,
      messages=[{"role": "user", "content": "Chart our revenue by quarter."}],
      mcp_servers=[
          {
              "type": "url",
              "url": "https://example-server.modelcontextprotocol.io/sse",
              "name": "example-mcp",
              "authorization_token": "YOUR_TOKEN",
          }
      ],
      tools=[{"type": "mcp_toolset", "mcp_server_name": "example-mcp"}],
      betas=["mcp-client-2026-11-21"],
  )

  print(response)
  ```

  ```typescript TypeScript
  import Anthropic from "@anthropic-ai/sdk";

  const client = new Anthropic();

  const response = await client.beta.messages.create({
    model: "claude-opus-5-6",
    max_tokens: 4096,
    messages: [
      {
        role: "user",
        content: "Chart our revenue by quarter."
      }
    ],
    mcp_servers: [
      {
        type: "url",
        url: "https://example-server.modelcontextprotocol.io/sse",
        name: "example-mcp",
        authorization_token: "YOUR_TOKEN"
      }
    ],
    tools: [
      {
        type: "mcp_toolset",
        mcp_server_name: "example-mcp"
      }
    ],
    betas: ["mcp-client-2026-11-21"]
  });

  console.log(JSON.stringify(response, null, 2));
  ```

  ```csharp C#
  using Anthropic;
  using Anthropic.Models.Beta;
  using Anthropic.Models.Beta.Messages;
  using Messages = Anthropic.Models.Messages;

  AnthropicClient client = new();

  var response = await client.Beta.Messages.Create(new MessageCreateParams
  {
      Model = Messages::Model.ClaudeOpus5_6,
      MaxTokens = 4096,
      Messages = [new BetaUserMessageParam { Content = "Chart our revenue by quarter." }],
      McpServers =
      [
          new()
          {
              Url = "https://example-server.modelcontextprotocol.io/sse",
              Name = "example-mcp",
              AuthorizationToken = "YOUR_TOKEN",
          },
      ],
      Tools = [new BetaMcpToolset("example-mcp")],
      Betas = [AnthropicBeta.McpClient2026_11_21],
  });

  Console.WriteLine(response);
  ```

  ```go Go
  client := anthropic.NewClient()

  response, err := client.Beta.Messages.New(context.TODO(), anthropic.BetaMessageNewParams{
  	Model:     anthropic.ModelClaudeOpus5_6,
  	MaxTokens: 4096,
  	Messages: []anthropic.BetaMessageParam{
  		anthropic.NewBetaUserMessage(anthropic.NewBetaTextBlock("Chart our revenue by quarter.")),
  	},
  	MCPServers: []anthropic.BetaRequestMCPServerURLDefinitionParam{
  		{
  			URL:                "https://example-server.modelcontextprotocol.io/sse",
  			Name:               "example-mcp",
  			AuthorizationToken: anthropic.String("YOUR_TOKEN"),
  		},
  	},
  	Tools: []anthropic.BetaToolUnionParam{
  		{OfMCPToolset: &anthropic.BetaMCPToolsetParam{
  			MCPServerName: "example-mcp",
  		}},
  	},
  	Betas: []anthropic.AnthropicBeta{anthropic.AnthropicBetaMCPClient2026_11_21},
  })
  if err != nil {
  	log.Fatal(err)
  }
  fmt.Println(response.RawJSON())
  ```

  ```java Java
  import com.anthropic.models.beta.AnthropicBeta;
  import com.anthropic.models.beta.messages.BetaMcpToolset;
  // ...
  import com.anthropic.models.beta.messages.BetaRequestMcpServerUrlDefinition;
  // ...

  void main() {
      AnthropicClient client = AnthropicOkHttpClient.fromEnv();

      MessageCreateParams params = MessageCreateParams.builder()
          .model(Model.CLAUDE_OPUS_5_6)
          .maxTokens(4096)
          .addUserMessage("Chart our revenue by quarter.")
          .addMcpServer(BetaRequestMcpServerUrlDefinition.builder()
              .url("https://example-server.modelcontextprotocol.io/sse")
              .name("example-mcp")
              .authorizationToken("YOUR_TOKEN")
              .build())
          .addTool(BetaMcpToolset.builder()
              .mcpServerName("example-mcp")
              .build())
          .addBeta(AnthropicBeta.MCP_CLIENT_2026_11_21)
          .build();

      BetaMessage response = client.beta().messages().create(params);
      IO.println(response);
  }
  ```

  ```php PHP
  use Anthropic\Beta\AnthropicBeta;
  // ...

  $client = new Client();

  $response = $client->beta->messages->create(
      maxTokens: 4096,
      messages: [
          ['role' => 'user', 'content' => 'Chart our revenue by quarter.']
      ],
      model: Model::CLAUDE_OPUS_5_6,
      mcpServers: [
          [
              'type' => 'url',
              'url' => 'https://example-server.modelcontextprotocol.io/sse',
              'name' => 'example-mcp',
              'authorization_token' => 'YOUR_TOKEN',
          ],
      ],
      tools: [
          [
              'type' => 'mcp_toolset',
              'mcp_server_name' => 'example-mcp',
          ],
      ],
      betas: [AnthropicBeta::MCP_CLIENT_2026_11_21],
  );

  echo $response;
  ```

  ```ruby Ruby
  require "anthropic"

  client = Anthropic::Client.new

  response = client.beta.messages.create(
    model: Anthropic::Model::CLAUDE_OPUS_5_6,
    max_tokens: 4096,
    messages: [
      { role: "user", content: "Chart our revenue by quarter." }
    ],
    mcp_servers: [
      {
        type: "url",
        url: "https://example-server.modelcontextprotocol.io/sse",
        name: "example-mcp",
        authorization_token: "YOUR_TOKEN"
      }
    ],
    tools: [
      {
        type: "mcp_toolset",
        mcp_server_name: "example-mcp"
      }
    ],
    betas: [Anthropic::AnthropicBeta::MCP_CLIENT_2026_11_21]
  )

  puts response
  ```

  ```rust Rust
  use anthropic::{
      Client,
      types::{
          beta::{
              AnthropicBeta,
              messages::{
                  BetaMcpToolset, BetaMessageParam, BetaRequestMcpServerUrlDefinition,
                  MessageCreateParams,
              },
          },
          messages::Model,
      },
  };

  #[tokio::main]
  async fn main() -> anthropic::Result<()> {
      let client = Client::from_env()?;

      let server = BetaRequestMcpServerUrlDefinition::builder()
          .name("example-mcp")
          .url("https://example-server.modelcontextprotocol.io/sse")
          .authorization_token("YOUR_TOKEN")
          .build();
      let question = BetaMessageParam::user("Chart our revenue by quarter.");
      let params = MessageCreateParams::builder()
          .model(Model::ClaudeOpus5_6)
          .max_tokens(4096)
          .messages([question])
          .add_mcp_server(server)
          .add_tool(BetaMcpToolset::new("example-mcp"))
          .add_beta(AnthropicBeta::McpClient2026_11_21)
          .build();
      let response = client.beta().messages().create(params).await?;
      println!("{response:#?}");
      Ok(())
  }
  ```
</CodeGroup>

The response can start with [`mcp_tool_listing` blocks](https://platform.claude.com/docs/en/agents-and-tools/mcp-connector#pin-mcp-tool-list), so find the `mcp_tool_result` block by its `type`. Each image in its `content` is a base64 `image` block:

```json
{
  "type": "mcp_tool_result",
  "tool_use_id": "mcptoolu_014Q35RayjACSWkSj4X2yov1",
  "is_error": false,
  "content": [
    {
      "type": "text",
      "text": "Revenue by quarter"
    },
    {
      "type": "image",
      "source": {
        "type": "base64",
        "media_type": "image/png",
        "data": "iVBORw0KGgoAAAANSUhEUgAA..."
      }
    }
  ]
}
```
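
A minimal sketch of that lookup, assuming you have the response's `content` array as parsed JSON (plain dictionaries). The `extract_images` helper and the sample data are hypothetical: the listing block is reduced to its `type`, and the image data is only the 8-byte PNG signature.

```python
import base64


def extract_images(content: list[dict]) -> list[tuple[str, bytes]]:
    """Hypothetical helper: return (media_type, bytes) for each tool-result image."""
    images = []
    for block in content:
        # Match on type, not position: other blocks can come first.
        if block["type"] != "mcp_tool_result":
            continue
        for item in block["content"]:
            if item["type"] == "image":
                source = item["source"]
                images.append((source["media_type"], base64.b64decode(source["data"])))
    return images


# Hypothetical sample, trimmed to the fields the helper reads.
sample_content = [
    {"type": "mcp_tool_listing"},
    {
        "type": "mcp_tool_result",
        "content": [
            {"type": "text", "text": "Revenue by quarter"},
            {
                "type": "image",
                "source": {
                    "type": "base64",
                    "media_type": "image/png",
                    "data": "iVBORw0KGgo=",
                },
            },
        ],
    },
]

for media_type, data in extract_images(sample_content):
    print(media_type, len(data))  # image/png 8
```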

### Continue a conversation that has images

Send the assistant message back unchanged and keep sending `mcp-client-2026-11-21`. With any other `mcp-client` header, a request that has an image in an `mcp_tool_result` block returns a 400 error.

Images you send back count toward the request’s [image limits](https://platform.claude.com/docs/en/build-with-claude/vision#image-limits-and-costs).
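
A minimal sketch of building the next turn, assuming the previous request body and response are parsed JSON dictionaries. The `build_follow_up` helper and the sample values are hypothetical. It copies the assistant content without editing it and keeps the image beta header.

```python
import copy

IMAGE_BETA = "mcp-client-2026-11-21"


def build_follow_up(request: dict, response: dict, user_text: str) -> tuple[dict, dict]:
    """Hypothetical helper: return (headers, body) for the next request."""
    # Copy the request so mcp_servers and tools carry over to the next turn.
    body = copy.deepcopy(request)
    body["messages"] += [
        # Send the assistant content back unchanged, images included.
        {"role": "assistant", "content": copy.deepcopy(response["content"])},
        {"role": "user", "content": user_text},
    ]
    # Any other mcp-client header returns a 400 error once images are in the history.
    return {"anthropic-beta": IMAGE_BETA}, body


# Hypothetical sample values, trimmed to the fields the helper reads.
request = {"messages": [{"role": "user", "content": "Chart our revenue by quarter."}]}
response = {"content": [{"type": "text", "text": "Here is the chart."}]}

headers, body = build_follow_up(request, response, "Which quarter was highest?")
print([message["role"] for message in body["messages"]])
# ['user', 'assistant', 'user']
```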

### Handle images that the API leaves out

When the API leaves an image out, you and Claude get a `text` block in its place, and the response continues. The block says that an image was left out, but its wording can change. Check each block’s `type` before you read it as an image.
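
A minimal sketch of that check, assuming one `mcp_tool_result` block as a parsed JSON dictionary. The `split_result` helper is hypothetical, and the notice text in the sample is made up for illustration; it is not the API's wording.

```python
def split_result(result: dict) -> tuple[list[dict], list[str]]:
    """Hypothetical helper: separate image sources from text in a tool result."""
    images, texts = [], []
    for item in result["content"]:
        # Branch on type only. The notice's wording can change, so don't parse it.
        if item["type"] == "image":
            images.append(item["source"])
        elif item["type"] == "text":
            texts.append(item["text"])
    return images, texts


# Hypothetical sample: the second text block stands in for an omitted image.
result = {
    "type": "mcp_tool_result",
    "content": [
        {"type": "text", "text": "Revenue by quarter"},
        {"type": "text", "text": "(placeholder notice)"},
    ],
}

images, texts = split_result(result)
if not images:
    # No image arrived, so fall back to showing the text blocks.
    print("\n".join(texts))
```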

The API always leaves images out in these cases:

* The request doesn’t send `mcp-client-2026-11-21`.
* The tool reports an error.
* You use Claude Mythos Preview or a Claude 4.7 or earlier model.
* You use a Microsoft Foundry deployment [hosted on Azure](https://platform.claude.com/docs/en/build-with-claude/claude-in-microsoft-foundry#hosting-options).

It can also leave them out in cases such as these:

* The image is animated, very small, or in a format other than JPEG, PNG, GIF, or WebP.
* The images are too large, or there are too many.
* The tool returns the image after a [fallback model](https://platform.claude.com/docs/en/build-with-claude/refusals-and-fallback/server-side-fallback) takes over.
* The request turns on [tool result clearing](https://platform.claude.com/docs/en/build-with-claude/context-editing#tool-result-clearing).
* The request includes a tool or MCP server that the API recognizes as a health or finance service.
* Your organization or workspace uses [customer-managed encryption keys](https://platform.claude.com/docs/en/manage-claude/cmek), [Access Transparency](https://platform.claude.com/docs/en/manage-claude/access-transparency), or [zero data retention](https://platform.claude.com/docs/en/manage-claude/api-and-data-retention).

## Multiple MCP servers

To connect to multiple MCP servers, add a definition for each server to `mcp_servers` and a matching `mcp_toolset` entry for each to the `tools` array:

```json
{
  "model": "claude-opus-5-6",
  "max_tokens": 1000,
  "messages": [
    {
      "role": "user",
      "content": "Use tools from both mcp-server-1 and mcp-server-2 to complete this task"
    }
  ],
  "mcp_servers": [
    {
      "type": "url",
      "url": "https://mcp.example1.com/sse",
      "name": "mcp-server-1",
      "authorization_token": "TOKEN1"
    },
    {
      "type": "url",
      "url": "https://mcp.example2.com/sse",
      "name": "mcp-server-2",
      "authorization_token": "TOKEN2"
    }
  ],
  "tools": [
    {
      "type": "mcp_toolset",
      "mcp_server_name": "mcp-server-1"
    },
    {
      "type": "mcp_toolset",
      "mcp_server_name": "mcp-server-2",
      "default_config": {
        "defer_loading": true
      }
    }
  ]
}
```

Claude chooses among the available tools by their names and descriptions, so clear, specific descriptions improve selection accuracy. For large tool sets (dozens of tools across several servers), consider enabling [`defer_loading`](https://platform.claude.com/docs/en/agents-and-tools/mcp-connector#tool-configuration-options) with the [Tool search tool](https://platform.claude.com/docs/en/agents-and-tools/tool-use/tool-search-tool) so that only the relevant tools are loaded for each query.
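
To keep the two arrays in sync as you add servers, you can generate both from one source. The following is a minimal sketch: the `build_mcp_params` helper and its arguments are hypothetical, and it leaves out the tool search tool definition, which you would add to `tools` separately.

```python
def build_mcp_params(servers: dict[str, tuple[str, str]], deferred: set[str]) -> dict:
    """Hypothetical helper: map name -> (url, token) to request parameters."""
    mcp_servers, tools = [], []
    for name, (url, token) in servers.items():
        mcp_servers.append(
            {"type": "url", "url": url, "name": name, "authorization_token": token}
        )
        # Each server gets one toolset whose mcp_server_name matches its name.
        toolset = {"type": "mcp_toolset", "mcp_server_name": name}
        if name in deferred:
            toolset["default_config"] = {"defer_loading": True}
        tools.append(toolset)
    return {"mcp_servers": mcp_servers, "tools": tools}


params = build_mcp_params(
    {
        "mcp-server-1": ("https://mcp.example1.com/sse", "TOKEN1"),
        "mcp-server-2": ("https://mcp.example2.com/sse", "TOKEN2"),
    },
    deferred={"mcp-server-2"},
)
```

The result has the same `mcp_servers` and `tools` values as the preceding request.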

## Authentication

For MCP servers that require OAuth authentication, you need an access token. Complete the OAuth flow to get the token before you call the API, pass it in the `authorization_token` parameter of the MCP server definition, and refresh it as needed.
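
One way to handle refresh is to cache the token and renew it shortly before it expires. This is a minimal, single-threaded sketch: `TokenCache`, `fetch_token`, and the 60-second margin are hypothetical, and it assumes your OAuth client returns a token together with its lifetime in seconds.

```python
import time
from collections.abc import Callable


class TokenCache:
    """Hypothetical helper: reuse a token until it is close to expiring."""

    def __init__(self, fetch: Callable[[], tuple[str, float]], margin: float = 60.0) -> None:
        self._fetch = fetch
        self._margin = margin  # Renew this many seconds before expiry.
        self._token = ""
        self._renew_at = float("-inf")  # Forces a fetch on first use.

    def get(self) -> str:
        now = time.monotonic()
        if now >= self._renew_at:
            self._token, expires_in = self._fetch()
            self._renew_at = now + expires_in - self._margin
        return self._token


def fetch_token() -> tuple[str, float]:
    # Hypothetical stub: replace with your OAuth refresh call.
    return "YOUR_TOKEN", 3600.0


tokens = TokenCache(fetch_token)

# Build the server definition for each request so it carries a current token.
server = {
    "type": "url",
    "url": "https://example-server.modelcontextprotocol.io/sse",
    "name": "example-mcp",
    "authorization_token": tokens.get(),
}
```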

### Obtaining an access token for testing

The MCP inspector walks you through the OAuth flow so you can get an access token for testing.

1. Run the inspector with the following command. You need Node.js installed on your machine.

   ```bash
   npx @modelcontextprotocol/inspector
   ```

2. In the sidebar on the left, for **Transport type**, select either **SSE** or **Streamable HTTP**.

3. Enter the URL of the MCP server.

4. In the pane on the right, find **Need to configure authentication?** and click **Open Auth Settings**.

5. Click **Quick OAuth Flow** and authorize on the OAuth screen.

6. Follow the steps in the **OAuth Flow Progress** section of the inspector and click **Continue** until you reach **Authentication complete**.

7. Copy the `access_token` value.

8. Paste it into the `authorization_token` field in your MCP server configuration.

### Using the access token

After you get an access token, set it as the `authorization_token` in your MCP server configuration:

```json
{
  "mcp_servers": [
    {
      "type": "url",
      "url": "https://example-server.modelcontextprotocol.io/sse",
      "name": "authenticated-server",
      "authorization_token": "YOUR_ACCESS_TOKEN_HERE"
    }
  ]
}
```
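
To keep the token out of source control, you can read it from the environment when you build the definition. In this minimal sketch, the `MCP_ACCESS_TOKEN` variable name and the `authenticated_server` helper are hypothetical.

```python
import os
from collections.abc import Mapping


def authenticated_server(env: Mapping[str, str] = os.environ) -> dict:
    """Hypothetical helper: build the server definition from an environment variable."""
    token = env.get("MCP_ACCESS_TOKEN")  # Hypothetical variable name.
    if not token:
        # Fail before the API call instead of sending an empty token.
        raise RuntimeError("Set MCP_ACCESS_TOKEN to your access token")
    return {
        "type": "url",
        "url": "https://example-server.modelcontextprotocol.io/sse",
        "name": "authenticated-server",
        "authorization_token": token,
    }
```

Pass the result in the request as `mcp_servers=[authenticated_server()]`.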

For details on the OAuth flow, see the [Authorization section](https://modelcontextprotocol.io/specification/2025-11-25/basic/authorization) of the MCP specification.

## Client-side MCP helpers

If you manage your own MCP client connection (for example, with local stdio servers, MCP prompts, or MCP resources), the SDK provides helper functions that convert between MCP types and Claude API types. With these helpers, you don’t need to write conversion code when you use an MCP SDK for your language (for example, the [TypeScript MCP SDK](https://github.com/modelcontextprotocol/typescript-sdk)) alongside the Anthropic SDK.

<Note>
  Use the [`mcp_servers` API parameter](https://platform.claude.com/docs/en/agents-and-tools/mcp-connector#using-the-mcp-connector-in-the-messages-api) when you have remote servers accessible by URL and only need tool support. Use the client-side helpers when you need local servers, prompts, resources, or more control over the connection with the base SDK.
</Note>

### Installation

Install both the Anthropic SDK and the MCP SDK:

<Tabs>
  <Tab title="Python">
    The MCP helpers are included in the `mcp` extra, which requires Python 3.10 or later:

    ```bash
    pip install "anthropic[mcp]"
    ```
  </Tab>

  <Tab title="TypeScript">
    ```bash
    npm install @anthropic-ai/sdk @modelcontextprotocol/sdk
    ```
  </Tab>

  <Tab title="C#">
    The helpers live in the separate `Anthropic.Mcp` package; the MCP client itself comes from the official [ModelContextProtocol package](https://www.nuget.org/packages/ModelContextProtocol):

    ```bash
    dotnet add package Anthropic.Mcp
    dotnet add package ModelContextProtocol
    ```
  </Tab>

  <Tab title="Go">
    The helpers live in the `mcp` subpackage of the Go SDK, which builds on the [MCP Go SDK](https://github.com/modelcontextprotocol/go-sdk):

    ```bash
    go get github.com/anthropics/anthropic-sdk-go/v2/mcp
    ```
  </Tab>

  <Tab title="Java">
    The helpers live in the separate `anthropic-java-mcp` artifact, which requires Java 17 or later (the base SDK supports Java 8). Add it alongside the base `anthropic-java` dependency:

    <Tabs>
      <Tab title="Gradle">
        ```kotlin
        implementation("com.anthropic:anthropic-java:3.27.0")
        implementation("com.anthropic:anthropic-java-mcp:3.27.0")
        ```
      </Tab>

      <Tab title="Maven">
        ```xml
        <dependency>
            <groupId>com.anthropic</groupId>
            <artifactId>anthropic-java</artifactId>
            <version>3.27.0</version>
        </dependency>
        <dependency>
            <groupId>com.anthropic</groupId>
            <artifactId>anthropic-java-mcp</artifactId>
            <version>3.27.0</version>
        </dependency>
        ```
      </Tab>
    </Tabs>
  </Tab>

  <Tab title="PHP">
    The helpers use the official [MCP PHP SDK](https://packagist.org/packages/mcp/sdk):

    ```bash
    composer require "anthropic-ai/sdk" "guzzlehttp/guzzle:^7" "mcp/sdk"
    ```
  </Tab>

  <Tab title="Ruby">
    The helpers use the official [`mcp` gem](https://rubygems.org/gems/mcp):

    ```bash
    bundle add anthropic mcp
    ```
  </Tab>

  <Tab title="Rust">
    The Rust SDK doesn’t have client-side MCP helpers. To use a remote server’s tools, set the [`mcp_servers` API parameter](https://platform.claude.com/docs/en/agents-and-tools/mcp-connector#using-the-mcp-connector-in-the-messages-api).
  </Tab>
</Tabs>

### Available helpers

Import the helpers for your language:

<CodeGroup exclude="shell">
  ```python Python
  from anthropic.lib.tools.mcp import (
      async_mcp_tool,
      mcp_message,
      mcp_resource_to_content,
      mcp_resource_to_file,
  )
  ```

  ```typescript TypeScript
  import {
    mcpTools,
    mcpMessages,
    mcpResourceToContent,
    mcpResourceToFile
  } from "@anthropic-ai/sdk/helpers/beta/mcp";
  ```

  ```csharp C#
  using Anthropic.Helpers.Beta;
  using Anthropic.Helpers.Beta.Mcp;
  ```

  ```go Go
  import (
  	"github.com/anthropics/anthropic-sdk-go/v2/mcp"
  )
  ```

  ```java Java
  import com.anthropic.helpers.McpBetaTool;
  import com.anthropic.mcp.BetaMcp;
  ```

  ```php PHP
  use Anthropic\Lib\Tools\BetaMcp;
  ```

  ```ruby Ruby
  require "anthropic"

  # The helpers are exposed on the Anthropic::Mcp module
  ```

  <CodeGroupItem language="Rust">
    The Rust SDK doesn’t have client-side MCP helpers.
  </CodeGroupItem>
</CodeGroup>

| Helper | Description |
| ----- | ----- |
| `async_mcp_tool(tool, mcp_client)` (typescript: `mcpTools(tools, mcpClient)`; csharp: `BetaMcp.ListToolsAsync(mcpClient)`; go: `mcp.NewBetaTools(tools, session)`; java: `BetaMcp.mcpTools(tools, mcpClient)`; php: `BetaMcp::tools($tools, $mcp)`; ruby: `Anthropic::Mcp.tools(tools, mcp_client)`) | Converts MCP tools to Claude API tools for use with `client.beta.messages.tool_runner()` (typescript: `client.beta.messages.toolRunner()`; java: `client.beta().messages().toolRunner()`; php: `$client->beta->messages->toolRunner()`; csharp: `client.Beta.Messages.ToolRunner()`; go: `client.Beta.Messages.NewToolRunner()`) |
| `mcp_message(message)` (typescript: `mcpMessages(messages)`; csharp: `BetaMcp.Messages(messages)`; go: `mcp.ToMessage(message)`; java: `BetaMcp.mcpMessages(messages)`; php: `BetaMcp::message($message)`; ruby: `Anthropic::Mcp.message(message)`) | Converts MCP prompt messages to Claude API message format |
| `mcp_resource_to_content(resource)` (typescript: `mcpResourceToContent(resource)`; csharp: `BetaMcp.ResourceToContent(resource)`; go: `mcp.ResourceToBlock(resource)`; java: `BetaMcp.mcpResourceContents(resource)`; php: `BetaMcp::resourceToContent($resource)`; ruby: `Anthropic::Mcp.resource_to_contents(resource)`) | Converts an MCP resource to a Claude API content block |
| `mcp_resource_to_file(resource)` (typescript: `mcpResourceToFile(resource)`; csharp: `BetaMcp.ResourceToFile(resource)`; go: `mcp.ResourceToFile(resource)`; java: `BetaMcp.mcpResourceFiles(resource)`; php: `BetaMcp::resourceToFile($resource)`; ruby: `Anthropic::Mcp.resource_to_files(resource)`) | Converts an MCP resource to a file object for upload |

### Use MCP tools

Convert MCP tools for use with the SDK’s [tool runner](https://platform.claude.com/docs/en/agents-and-tools/tool-use/tool-runner), which handles tool execution automatically:

<CodeGroup exclude="shell">
  ```python Python
  import asyncio

  from anthropic import AsyncAnthropic
  from anthropic.lib.tools.mcp import async_mcp_tool
  from mcp import ClientSession
  from mcp.client.stdio import StdioServerParameters, stdio_client

  client = AsyncAnthropic()


  async def main() -> None:
      # Connect to an MCP server
      server_params = StdioServerParameters(command="mcp-server")
      async with stdio_client(server_params) as (read, write):
          async with ClientSession(read, write) as mcp_client:
              await mcp_client.initialize()

              # List tools and convert them for the Claude API
              tools_result = await mcp_client.list_tools()
              runner = client.beta.messages.tool_runner(
                  model="claude-opus-5-6",
                  max_tokens=1024,
                  messages=[
                      {"role": "user", "content": "What tools do you have available?"},
                  ],
                  tools=[async_mcp_tool(tool, mcp_client) for tool in tools_result.tools],
              )

              final_message = await runner.until_done()
              print(final_message)


  asyncio.run(main())
  ```

  ```typescript TypeScript
  import Anthropic from "@anthropic-ai/sdk";
  import {
    mcpTools,
    type MCPCallToolResultLike,
    type MCPClientLike
  } from "@anthropic-ai/sdk/helpers/beta/mcp";
  import { Client } from "@modelcontextprotocol/sdk/client/index.js";
  import { StdioClientTransport } from "@modelcontextprotocol/sdk/client/stdio.js";

  const anthropic = new Anthropic();

  // Connect to an MCP server
  const transport = new StdioClientTransport({ command: "mcp-server", args: [] });
  const mcpClient = new Client({ name: "my-client", version: "1.0.0" });
  await mcpClient.connect(transport);

  // List tools and convert them for the Claude API
  const { tools } = await mcpClient.listTools();

  // The MCP SDK's callTool return type still includes a legacy result shape that
  // mcpTools does not accept; narrow it. Drop this once MCPClientLike widens.
  const mcpClientForTools: MCPClientLike = {
    callTool: (params) => mcpClient.callTool(params) as Promise<MCPCallToolResultLike>
  };

  const finalMessage = await anthropic.beta.messages.toolRunner({
    model: "claude-opus-5-6",
    max_tokens: 1024,
    messages: [{ role: "user", content: "What tools do you have available?" }],
    tools: mcpTools(tools, mcpClientForTools)
  });

  console.log(finalMessage);
  ```

  ```csharp C#
  using Anthropic;
  using Anthropic.Helpers.Beta;
  using Anthropic.Helpers.Beta.Mcp;
  using Anthropic.Models.Beta.Messages;
  using ModelContextProtocol.Client;
  using Messages = Anthropic.Models.Messages;

  var anthropic = new AnthropicClient();

  // Connect to an MCP server
  await using var mcpClient = await McpClient.CreateAsync(
      new StdioClientTransport(new StdioClientTransportOptions { Command = "mcp-server" })
  );

  // List tools and convert them for the Claude API
  var tools = await BetaMcp.ListToolsAsync(mcpClient);
  var runner = anthropic.Beta.Messages.ToolRunner(
      new MessageCreateParams
      {
          Model = Messages::Model.ClaudeOpus5_6,
          MaxTokens = 1024,
          Messages = [new BetaUserMessageParam { Content = "What tools do you have available?" }],
      },
      tools
  );

  var finalMessage = await runner.RunUntilDoneAsync();
  Console.WriteLine(finalMessage);
  ```

  ```go Go
  package main

  import (
  	"context"
  	"fmt"
  	"log"
  	"os/exec"

  	"github.com/anthropics/anthropic-sdk-go/v2"
  	"github.com/anthropics/anthropic-sdk-go/v2/mcp"
  	mcpsdk "github.com/modelcontextprotocol/go-sdk/mcp"
  )

  func main() {
  	client := anthropic.NewClient()
  	ctx := context.Background()

  	// Connect to an MCP server
  	mcpClient := mcpsdk.NewClient(&mcpsdk.Implementation{Name: "my-client", Version: "1.0.0"}, nil)
  	session, err := mcpClient.Connect(ctx, &mcpsdk.CommandTransport{Command: exec.Command("mcp-server")}, nil)
  	if err != nil {
  		log.Fatal(err)
  	}
  	defer session.Close()

  	// List tools and convert them for the Claude API
  	toolsResult, err := session.ListTools(ctx, nil)
  	if err != nil {
  		log.Fatal(err)
  	}
  	betaTools, err := mcp.NewBetaTools(toolsResult.Tools, session)
  	if err != nil {
  		log.Fatal(err)
  	}

  	runner := client.Beta.Messages.NewToolRunner(betaTools, anthropic.BetaToolRunnerParams{
  		BetaMessageNewParams: anthropic.BetaMessageNewParams{
  			Model:     anthropic.ModelClaudeOpus5_6,
  			MaxTokens: 1024,
  			Messages: []anthropic.BetaMessageParam{
  				anthropic.NewBetaUserMessage(anthropic.NewBetaTextBlock("What tools do you have available?")),
  			},
  		},
  	})

  	finalMessage, err := runner.RunToCompletion(ctx)
  	if err != nil {
  		log.Fatal(err)
  	}
  	fmt.Println(finalMessage.RawJSON())
  }
  ```

  ```java Java
  import com.anthropic.helpers.BetaToolRunner;
  import com.anthropic.helpers.McpBetaTool;
  import com.anthropic.mcp.BetaMcp;
  import com.anthropic.models.beta.messages.BetaMessage;
  import com.anthropic.models.beta.messages.MessageCreateParams;
  import com.anthropic.models.messages.Model;
  import io.modelcontextprotocol.client.McpClient;
  import io.modelcontextprotocol.client.McpSyncClient;
  import io.modelcontextprotocol.client.transport.ServerParameters;
  import io.modelcontextprotocol.client.transport.StdioClientTransport;
  import io.modelcontextprotocol.json.McpJsonDefaults;
  import io.modelcontextprotocol.spec.McpSchema;
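  import com.anthropic.client.AnthropicClient;
  import com.anthropic.client.okhttp.AnthropicOkHttpClient;
  import java.util.List;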

  void main() throws Exception {
      AnthropicClient anthropic = AnthropicOkHttpClient.fromEnv();

      // Connect to an MCP server
      StdioClientTransport transport = new StdioClientTransport(
          ServerParameters.builder("mcp-server").build(), McpJsonDefaults.getMapper());

      try (McpSyncClient mcpClient = McpClient.sync(transport)
              .clientInfo(new McpSchema.Implementation("my-client", "1.0.0"))
              .build()) {

          mcpClient.initialize();

          // List tools and convert them for the Claude API
          List<McpBetaTool> betaTools = BetaMcp.mcpTools(mcpClient.listTools().tools(), mcpClient);

          MessageCreateParams params = MessageCreateParams.builder()
              .model(Model.CLAUDE_OPUS_5_6)
              .maxTokens(1024L)
              .addUserMessage("What tools do you have available?")
              .addTools(betaTools)
              .build();

          // The runner yields one message for each assistant turn; the last is the final response
          BetaToolRunner runner = anthropic.beta().messages().toolRunner(params);
          BetaMessage finalMessage = null;
          for (BetaMessage message : runner) {
              finalMessage = message;
          }
          IO.println(finalMessage);
      }
  }
  ```

  ```php PHP
  // Alias the SDK client so it doesn't collide with Mcp\Client
  use Anthropic\Client as Anthropic;
  use Anthropic\Lib\Tools\BetaMcp;
  use Mcp\Client;
  use Mcp\Client\Transport\HttpTransport;

  $anthropic = new Anthropic();

  // Connect to an MCP server. The PHP MCP client connects over HTTP; point this
  // at your server's endpoint.
  $mcp = Client::builder()->build();
  $mcp->connect(new HttpTransport('http://localhost:8000/mcp'));

  // List tools and convert them for the Claude API
  $runner = $anthropic->beta->messages->toolRunner(
      maxTokens: 1024,
      messages: [['role' => 'user', 'content' => 'What tools do you have available?']],
      model: 'claude-opus-5-6',
      tools: BetaMcp::tools($mcp->listTools()->tools, $mcp),
  );

  echo $runner->runUntilDone(), "\n";
  ```

  ```ruby Ruby
  require "anthropic"
  require "mcp"

  anthropic = Anthropic::Client.new

  # Connect to an MCP server
  transport = MCP::Client::Stdio.new(command: "mcp-server")
  mcp_client = MCP::Client.new(transport: transport)
  mcp_client.connect

  # List tools and convert them for the Claude API
  runner = anthropic.beta.messages.tool_runner(
    model: "claude-opus-5-6",
    max_tokens: 1024,
    messages: [{ role: "user", content: "What tools do you have available?" }],
    tools: Anthropic::Mcp.tools(mcp_client.tools, mcp_client)
  )

  final_message = runner.run_until_finished.last
  puts final_message
  ```

  <CodeGroupItem language="Rust">
    The Rust SDK doesn’t have client-side MCP helpers. To use a remote server’s tools, set the [`mcp_servers` API parameter](https://platform.claude.com/docs/en/agents-and-tools/mcp-connector#using-the-mcp-connector-in-the-messages-api).
  </CodeGroupItem>
</CodeGroup>

### Use MCP prompts

Convert MCP prompt messages into Claude API message format. These snippets reuse the connected MCP client and the Claude client from the tools example:

<CodeGroup exclude="shell">
  ```python Python
  from anthropic.lib.tools.mcp import mcp_message

  prompt = await mcp_client.get_prompt(name="my-prompt")
  response = await client.beta.messages.create(
      model="claude-opus-5-6",
      max_tokens=1024,
      messages=[mcp_message(message) for message in prompt.messages],
  )

  print(response)
  ```

  ```typescript TypeScript
  import { mcpMessages } from "@anthropic-ai/sdk/helpers/beta/mcp";

  const { messages } = await mcpClient.getPrompt({ name: "my-prompt" });
  const response = await anthropic.beta.messages.create({
    model: "claude-opus-5-6",
    max_tokens: 1024,
    messages: mcpMessages(messages)
  });

  console.log(response);
  ```

  ```csharp C#
  var prompt = await mcpClient.GetPromptAsync("my-prompt");
  var response = await anthropic.Beta.Messages.Create(
      new MessageCreateParams
      {
          Model = Messages::Model.ClaudeOpus5_6,
          MaxTokens = 1024,
          Messages = BetaMcp.Messages(prompt.Messages),
      }
  );

  Console.WriteLine(response);
  ```

  ```go Go
  prompt, err := session.GetPrompt(ctx, &mcpsdk.GetPromptParams{Name: "my-prompt"})
  if err != nil {
  	log.Fatal(err)
  }

  messages := make([]anthropic.BetaMessageParam, 0, len(prompt.Messages))
  for _, promptMessage := range prompt.Messages {
  	message, err := mcp.ToMessage(promptMessage)
  	if err != nil {
  		log.Fatal(err)
  	}
  	messages = append(messages, message)
  }

  response, err := client.Beta.Messages.New(ctx, anthropic.BetaMessageNewParams{
  	Model:     anthropic.ModelClaudeOpus5_6,
  	MaxTokens: 1024,
  	Messages:  messages,
  })
  if err != nil {
  	log.Fatal(err)
  }
  fmt.Println(response.RawJSON())
  ```

  ```java Java
  McpSchema.GetPromptResult prompt = mcpClient.getPrompt(
      new McpSchema.GetPromptRequest("my-prompt", Map.of()));

  BetaMessage response = anthropic.beta().messages().create(MessageCreateParams.builder()
      .model(Model.CLAUDE_OPUS_5_6)
      .maxTokens(1024L)
      .messages(BetaMcp.mcpMessages(prompt.messages()))
      .build());

  IO.println(response);
  ```

  ```php PHP
  $prompt = $mcp->getPrompt('my-prompt');

  $response = $anthropic->beta->messages->create(
      maxTokens: 1024,
      messages: array_map(BetaMcp::message(...), $prompt->messages),
      model: 'claude-opus-5-6',
  );

  echo $response, "\n";
  ```

  ```ruby Ruby
  prompt = mcp_client.get_prompt(name: "my-prompt")

  response = anthropic.beta.messages.create(
    model: "claude-opus-5-6",
    max_tokens: 1024,
    messages: prompt["messages"].map { |message| Anthropic::Mcp.message(message) }
  )

  puts response
  ```

  <CodeGroupItem language="Rust">
    The Rust SDK doesn’t have client-side MCP helpers.
  </CodeGroupItem>
</CodeGroup>

### Use MCP resources

Convert MCP resources into content blocks to include in messages, or into file objects for upload. These snippets reuse the connected MCP client and the Claude client from the tools example:

<CodeGroup exclude="shell">
  ```python Python
  from anthropic.lib.tools.mcp import (
      mcp_resource_to_content,
      mcp_resource_to_file,
  )

  # As a content block in a message
  resource = await mcp_client.read_resource(uri="file:///path/to/doc.txt")
  response = await client.beta.messages.create(
      model="claude-opus-5-6",
      max_tokens=1024,
      messages=[
          {
              "role": "user",
              "content": [
                  mcp_resource_to_content(resource),
                  {"type": "text", "text": "Summarize this document"},
              ],
          }
      ],
  )
  print(response)

  # As a file upload
  file_resource = await mcp_client.read_resource(
      uri="file:///path/to/data.json",
  )
  uploaded = await client.files.upload(
      file=mcp_resource_to_file(file_resource),
  )
  print(uploaded.id)
  ```

  ```typescript TypeScript
  import { mcpResourceToContent, mcpResourceToFile } from "@anthropic-ai/sdk/helpers/beta/mcp";

  // As a content block in a message
  const resource = await mcpClient.readResource({ uri: "file:///path/to/doc.txt" });
  const response = await anthropic.beta.messages.create({
    model: "claude-opus-5-6",
    max_tokens: 1024,
    messages: [
      {
        role: "user",
        content: [
          mcpResourceToContent(resource),
          { type: "text", text: "Summarize this document" }
        ]
      }
    ]
  });
  console.log(response);

  // As a file upload
  const fileResource = await mcpClient.readResource({ uri: "file:///path/to/data.json" });
  const uploaded = await anthropic.files.upload({ file: mcpResourceToFile(fileResource) });
  console.log(uploaded.id);
  ```

  ```csharp C#
  // As a content block in a message
  var resource = await mcpClient.ReadResourceAsync("file:///path/to/doc.txt");
  var response = await anthropic.Beta.Messages.Create(
      new MessageCreateParams
      {
          Model = Messages::Model.ClaudeOpus5_6,
          MaxTokens = 1024,
          Messages =
          [
              new BetaUserMessageParam
              {
                  Content = new BetaMessageContentParam(
                      [
                          BetaMcp.ResourceToContent(resource),
                          new BetaTextBlockParam { Text = "Summarize this document" },
                      ]
                  ),
              },
          ],
      }
  );

  Console.WriteLine(response);

  // As a file upload
  var fileResource = await mcpClient.ReadResourceAsync("file:///path/to/data.json");
  var (filename, data, mediaType) = BetaMcp.ResourceToFile(fileResource);

  // Build the file part explicitly so the resource's file name and MIME type
  // carry through to the upload.
  var file = new BinaryContent { Stream = new MemoryStream(data), FileName = filename };
  if (mediaType is not null)
  {
      file.ContentType = new(mediaType);
  }

  var uploaded = await anthropic.Files.Upload(new FileUploadParams { File = file });
  Console.WriteLine(uploaded.ID);
  ```

  ```go Go
  // As a content block in a message
  resource, err := session.ReadResource(ctx, &mcpsdk.ReadResourceParams{URI: "file:///path/to/doc.txt"})
  if err != nil {
  	log.Fatal(err)
  }
  block, err := mcp.ResourceToBlock(resource)
  if err != nil {
  	log.Fatal(err)
  }

  response, err := client.Beta.Messages.New(ctx, anthropic.BetaMessageNewParams{
  	Model:     anthropic.ModelClaudeOpus5_6,
  	MaxTokens: 1024,
  	Messages: []anthropic.BetaMessageParam{
  		anthropic.NewBetaUserMessage(
  			// ResourceToBlock returns the tool-result content union; message
  			// content is a separate union type, so re-wrap the shared variants
  			// (mcp.ToMessage does the same internally).
  			anthropic.BetaContentBlockParamUnion{
  				OfText:     block.OfText,
  				OfImage:    block.OfImage,
  				OfDocument: block.OfDocument,
  			},
  			anthropic.NewBetaTextBlock("Summarize this document"),
  		),
  	},
  })
  if err != nil {
  	log.Fatal(err)
  }
  fmt.Println(response.RawJSON())

  // As a file upload
  fileResult, err := session.ReadResource(ctx, &mcpsdk.ReadResourceParams{URI: "file:///path/to/data.json"})
  if err != nil {
  	log.Fatal(err)
  }
  fileReader, err := mcp.ResourceToFile(fileResult)
  if err != nil {
  	log.Fatal(err)
  }
  uploaded, err := client.Files.Upload(ctx, anthropic.FileUploadParams{File: fileReader})
  if err != nil {
  	log.Fatal(err)
  }
  fmt.Println(uploaded.ID)
  ```

  ```java Java
  // As a content block in a message
  McpSchema.ReadResourceResult resource = mcpClient.readResource(
      new McpSchema.ReadResourceRequest("file:///path/to/doc.txt"));

  List<BetaContentBlockParam> content =
      new ArrayList<>(BetaMcp.mcpResourceContents(resource));
  content.add(BetaContentBlockParam.ofText(
      BetaTextBlockParam.builder()
          .text("Summarize this document")
          .build()));

  BetaMessage response = anthropic.beta().messages().create(MessageCreateParams.builder()
      .model(Model.CLAUDE_OPUS_5_6)
      .maxTokens(1024L)
      .addUserMessageOfContentBlockParams(content)
      .build());

  IO.println(response);

  // As a file upload
  McpSchema.ReadResourceResult fileResource = mcpClient.readResource(
      new McpSchema.ReadResourceRequest("file:///path/to/data.json"));

  McpResourceFile resourceFile = BetaMcp.mcpResourceFiles(fileResource).getFirst();

  // Build the file part explicitly so the resource's file name and MIME type
  // carry through to the upload.
  MultipartField.Builder<InputStream> fileField = MultipartField.<InputStream>builder()
      .value(new ByteArrayInputStream(resourceFile.content()))
      .filename(resourceFile.filename());
  resourceFile.mimeType().ifPresent(fileField::contentType);

  var uploaded = anthropic.files().upload(FileUploadParams.builder()
      .file(fileField.build())
      .build());

  IO.println(uploaded.id());
  ```

  ```php PHP
  // As a content block in a message
  $resource = $mcp->readResource('file:///path/to/doc.txt');

  $response = $anthropic->beta->messages->create(
      maxTokens: 1024,
      messages: [
          [
              'role' => 'user',
              'content' => [
                  BetaMcp::resourceToContent($resource),
                  ['type' => 'text', 'text' => 'Summarize this document'],
              ],
          ],
      ],
      model: 'claude-opus-5-6',
  );

  echo $response, "\n";

  // As a file upload
  $fileResource = $mcp->readResource('file:///path/to/data.json');
  $file = $anthropic->files->upload(file: BetaMcp::resourceToFile($fileResource));
  echo $file->id, "\n";
  ```

  ```ruby Ruby
  # As a content block in a message
  resource = mcp_client.read_resource(uri: "file:///path/to/doc.txt")

  response = anthropic.beta.messages.create(
    model: "claude-opus-5-6",
    max_tokens: 1024,
    messages: [
      {
        role: "user",
        content: [
          *Anthropic::Mcp.resource_to_contents(resource),
          { type: "text", text: "Summarize this document" }
        ]
      }
    ]
  )

  puts response

  # As a file upload
  file_resource = mcp_client.read_resource(uri: "file:///path/to/data.json")
  file = Anthropic::Mcp.resource_to_files(file_resource).first
  uploaded_file = anthropic.files.upload(file: file)
  puts uploaded_file.id
  ```

  <CodeGroupItem language="Rust">
    The Rust SDK doesn’t have client-side MCP helpers.
  </CodeGroupItem>
</CodeGroup>

### Error handling

If the Claude API doesn’t support an MCP value, the conversion functions throw `UnsupportedMCPValueError` (go: `UnsupportedValueError`, returned as an error rather than thrown; java, csharp: `AnthropicInvalidDataException`). Unsupported content types, unsupported MIME types, and resource links can all cause this error. Resolve resource links with your MCP client before converting.
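
If one unsupported value shouldn’t stop a whole conversion, you can catch the error for each value. The following is a minimal sketch: `convert_supported` is a hypothetical helper, not part of the SDK, and it takes the conversion function and error class as arguments.

```python
from collections.abc import Callable, Iterable
from typing import Any


def convert_supported(
    values: Iterable[Any],
    convert: Callable[[Any], Any],
    unsupported_error: type[Exception],
) -> tuple[list[Any], list[tuple[Any, Exception]]]:
    """Hypothetical helper: convert each MCP value and set aside unsupported ones."""
    converted: list[Any] = []
    skipped: list[tuple[Any, Exception]] = []
    for value in values:
        try:
            converted.append(convert(value))
        except unsupported_error as error:
            # Keep the original value so the caller can log or resolve it
            skipped.append((value, error))
    return converted, skipped
```

For example, `convert_supported(prompt.messages, mcp_message, UnsupportedMCPValueError)` would convert a prompt. Dropping a message can change a prompt’s meaning, so check the skipped values before sending the request.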

## Batch requests

You can include `mcp_servers` in [Message Batches API](https://platform.claude.com/docs/en/build-with-claude/batch-processing) requests. MCP tool calls through the Batches API are priced the same as those in regular Messages API requests.
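
As a sketch, each batch entry carries its own `mcp_servers` and matching `mcp_toolset` inside `params`. The `mcp_batch_request` helper, server URL, token, IDs, and questions below are illustrative placeholders.

```python
import json


def mcp_batch_request(custom_id: str, question: str) -> dict:
    """Hypothetical helper: build one batch entry that uses an MCP server."""
    return {
        "custom_id": custom_id,
        "params": {
            "model": "claude-opus-5-6",
            "max_tokens": 1024,
            "messages": [{"role": "user", "content": question}],
            # Placeholder server definition; replace with your own values
            "mcp_servers": [
                {
                    "type": "url",
                    "url": "https://mcp.example.com/sse",
                    "name": "example-mcp",
                    "authorization_token": "YOUR_TOKEN",
                }
            ],
            # The toolset refers to the server by name
            "tools": [{"type": "mcp_toolset", "mcp_server_name": "example-mcp"}],
        },
    }


batch_body = {
    "requests": [
        mcp_batch_request("request-1", "What tools do you have available?"),
        mcp_batch_request("request-2", "Summarize the available resources."),
    ]
}
print(json.dumps(batch_body, indent=2))
```

This sketch builds only the request body. It assumes you also send the MCP connector beta header when you create the batch.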

## Turn off the MCP connector for your organization

An organization admin can turn off **Allow access to the MCP connector** on the [**Capabilities**](https://platform.claude.com/settings/capabilities) page of the Claude Console. The setting is on by default, and a change can take up to an hour to apply. With the setting off:

* A Messages API request that includes `mcp_servers` fails with the error code `organization_mcp_servers_disabled`.
* In a message batch, each request that includes `mcp_servers` gets an `errored` result.
* In Claude Managed Agents, [sessions can’t use MCP servers](https://platform.claude.com/docs/en/managed-agents/mcp-connector#when-your-organization-turns-off-the-mcp-connector).

The setting is available only on the Claude API, Claude Platform on AWS, and Claude Models on Google Cloud (Anthropic managed).

The setting doesn’t affect MCP clients that you run yourself. To keep using MCP tools, you can run your own client with the [client-side MCP helpers](https://platform.claude.com/docs/en/agents-and-tools/mcp-connector#client-side-mcp-helpers).
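
To find batch requests that you might rerun through your own client, you can match `errored` results against the requests that included `mcp_servers`. This is a minimal sketch: `errored_mcp_requests` is a hypothetical helper, and it assumes you have the batch requests and results as plain dictionaries keyed by `custom_id`.

```python
def errored_mcp_requests(requests: list[dict], results: list[dict]) -> list[str]:
    """Hypothetical helper: return IDs of errored requests that used mcp_servers."""
    # Collect the IDs of requests that included at least one MCP server
    uses_mcp = {
        request["custom_id"]
        for request in requests
        if request["params"].get("mcp_servers")
    }
    # Match by custom_id rather than position (assumed result shape: result.type)
    return [
        item["custom_id"]
        for item in results
        if item["custom_id"] in uses_mcp and item["result"]["type"] == "errored"
    ]
```

A request can error for other reasons, so inspect each error before you retry it.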

## Data retention

The MCP connector is not covered by zero data retention (ZDR) arrangements. Data exchanged with MCP servers, including tool definitions and execution results, is retained according to Anthropic’s standard data retention policy.

## Migration guide

If you’re using the deprecated `mcp-client-2025-04-04` beta header, follow this guide to migrate to `mcp-client-2025-11-20`.

### Key changes

1. **New beta header:** Change from `mcp-client-2025-04-04` to `mcp-client-2025-11-20`.
2. **Tool configuration moved:** Tool configuration now lives in the `tools` array as MCPToolset objects, not in the MCP server definition.
3. **More flexible configuration:** The new pattern supports allowlisting, denylisting, and per-tool configuration.

### Migration steps

**Before (deprecated):**

```json
{
  "model": "claude-opus-5-6",
  "max_tokens": 1000,
  "messages": [
    // ...
  ],
  "mcp_servers": [
    {
      "type": "url",
      "url": "https://mcp.example.com/sse",
      "name": "example-mcp",
      "authorization_token": "YOUR_TOKEN",
      "tool_configuration": {
        "enabled": true,
        "allowed_tools": ["tool1", "tool2"]
      }
    }
  ]
}
```

**After (current):**

```json
{
  "model": "claude-opus-5-6",
  "max_tokens": 1000,
  "messages": [
    // ...
  ],
  "mcp_servers": [
    {
      "type": "url",
      "url": "https://mcp.example.com/sse",
      "name": "example-mcp",
      "authorization_token": "YOUR_TOKEN"
    }
  ],
  "tools": [
    {
      "type": "mcp_toolset",
      "mcp_server_name": "example-mcp",
      "default_config": {
        "enabled": false
      },
      "configs": {
        "tool1": {
          "enabled": true
        },
        "tool2": {
          "enabled": true
        }
      }
    }
  ]
}
```

### Common migration patterns

| Old pattern | New pattern |
| ----- | ----- |
| No `tool_configuration` (all tools enabled) | MCPToolset with no `default_config` or `configs` |
| `tool_configuration.enabled: false` | MCPToolset with `default_config.enabled: false` |
| `tool_configuration.allowed_tools: [...]` | MCPToolset with `default_config.enabled: false` and specific tools enabled in `configs` |
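
The three patterns in this table can be sketched as a single conversion over a request body. `migrate_request` is a hypothetical helper.

```python
import copy


def migrate_request(body: dict) -> dict:
    """Hypothetical helper: move tool_configuration into mcp_toolset entries."""
    migrated = copy.deepcopy(body)  # Leave the caller's request unchanged
    toolsets = []
    for server in migrated.get("mcp_servers", []):
        # The field no longer belongs in the server definition
        config = server.pop("tool_configuration", None) or {}
        toolset = {"type": "mcp_toolset", "mcp_server_name": server["name"]}
        allowed = config.get("allowed_tools")
        if config.get("enabled") is False:
            # All tools disabled
            toolset["default_config"] = {"enabled": False}
        elif allowed is not None:
            # Allowlist: disable by default, then enable the listed tools
            toolset["default_config"] = {"enabled": False}
            toolset["configs"] = {name: {"enabled": True} for name in allowed}
        # Otherwise all tools stay enabled, so the toolset needs no extra fields
        toolsets.append(toolset)
    if toolsets:
        migrated["tools"] = migrated.get("tools", []) + toolsets
    return migrated
```

The sketch rewrites only the body. You still need to change the beta header yourself.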

## Deprecated version: mcp-client-2025-04-04

<Warning>
  This version is deprecated. Migrate to `mcp-client-2025-11-20` using the preceding [migration guide](https://platform.claude.com/docs/en/agents-and-tools/mcp-connector#migration-guide).
</Warning>

The previous version of the MCP connector included tool configuration directly in the MCP server definition:

```json
{
  "mcp_servers": [
    {
      "type": "url",
      "url": "https://example-server.modelcontextprotocol.io/sse",
      "name": "example-mcp",
      "authorization_token": "YOUR_TOKEN",
      "tool_configuration": {
        "enabled": true,
        "allowed_tools": ["example_tool_1", "example_tool_2"]
      }
    }
  ]
}
```

### Deprecated field descriptions

| Property | Type | Description |
| ----- | ----- | ----- |
| `tool_configuration` | object | **Deprecated:** Use an MCPToolset in the `tools` array instead |
| `tool_configuration.enabled` | boolean | **Deprecated:** Use `default_config.enabled` in the MCPToolset instead |
| `tool_configuration.allowed_tools` | array | **Deprecated:** Use the allowlist pattern with `configs` in the MCPToolset instead |

## Availability

The MCP connector is in beta on every model.

### API support

* **[Messages API](https://platform.claude.com/docs/en/build-with-claude/working-with-messages)**: Pass `mcp_servers` and a matching `mcp_toolset` in `tools` on each request. For OAuth servers, you obtain and refresh the access token yourself and pass it as `authorization_token`.
* **[Managed Agents](https://platform.claude.com/docs/en/managed-agents/overview)**: Declare MCP servers on the agent. Each session supplies credentials by referencing a vault, so secrets stay out of the agent definition.

#### Claude API, [Claude Platform on AWS](https://platform.claude.com/docs/en/build-with-claude/claude-platform-on-aws), [Claude Models on Google Cloud (Anthropic managed)](https://platform.claude.com/docs/en/build-with-claude/claude-models-on-google-cloud/anthropic-managed)

| API | Status | Models |
| ----- | ----- | ----- |
| [Messages API](https://platform.claude.com/docs/en/build-with-claude/working-with-messages) | Beta | [All models](https://platform.claude.com/docs/en/models/overview) |
| [Managed Agents](https://platform.claude.com/docs/en/managed-agents/overview) | Beta | All models |

#### [Microsoft Foundry](https://platform.claude.com/docs/en/build-with-claude/claude-in-microsoft-foundry)

| API | Status | Models |
| ----- | ----- | ----- |
| [Messages API](https://platform.claude.com/docs/en/build-with-claude/working-with-messages) | Beta | All models |

### Required beta headers

[Beta headers overview](https://platform.claude.com/docs/en/api/beta-headers)

Beta headers allow you to access experimental features and new model capabilities before they become part of the standard API.

| Header | APIs | Cloud platforms |
| ----- | ----- | ----- |
| `mcp-client-2026-11-21` or `mcp-client-2026-09-15` or `mcp-client-2025-11-20` | [Messages API](https://platform.claude.com/docs/en/build-with-claude/working-with-messages) | Claude API, Claude Models on Google Cloud (Anthropic managed) |
| `mcp-client-2026-11-21` or `mcp-client-2025-11-20` | [Messages API](https://platform.claude.com/docs/en/build-with-claude/working-with-messages) | Claude Platform on AWS, Microsoft Foundry |
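
If you target more than one platform, you can check a header value against this table before sending it in `anthropic-beta`. The following is a minimal sketch; the `beta_header` helper and `SUPPORTED_HEADERS` mapping are illustrative, not part of the SDK.

```python
ALL_THREE = {"mcp-client-2026-11-21", "mcp-client-2026-09-15", "mcp-client-2025-11-20"}
WITHOUT_2026_09_15 = {"mcp-client-2026-11-21", "mcp-client-2025-11-20"}

# Illustrative mapping copied from the table of required beta headers
SUPPORTED_HEADERS = {
    "Claude API": ALL_THREE,
    "Claude Models on Google Cloud (Anthropic managed)": ALL_THREE,
    "Claude Platform on AWS": WITHOUT_2026_09_15,
    "Microsoft Foundry": WITHOUT_2026_09_15,
}


def beta_header(platform: str, version: str = "mcp-client-2026-11-21") -> dict[str, str]:
    """Hypothetical helper: return the beta header, or fail if the platform lacks it."""
    if version not in SUPPORTED_HEADERS[platform]:
        raise ValueError(f"{version} is not listed for {platform}")
    return {"anthropic-beta": version}
```

The default, `mcp-client-2026-11-21`, is listed for all four platforms.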

### Data handling

[Data handling overview](https://platform.claude.com/docs/en/manage-claude/api-and-data-retention#feature-eligibility)

| Item | Zero data retention | HIPAA |
| ----- | ----- | ----- |
| Status | Not eligible | Not eligible |
| Details | Data retained according to standard policy. [Learn more](https://platform.claude.com/docs/en/agents-and-tools/mcp-connector#data-retention) | — |

Applicable endpoints:

* `/v1/messages` with `mcp_servers`