---
title: Remote MCP servers
url: https://platform.claude.com/docs/en/agents-and-tools/remote-mcp-servers
description: Connect Claude to third-party remote MCP servers through the MCP connector API. Browse example servers and review the steps to connect.
---

Several companies host remote Model Context Protocol (MCP) servers that developers can connect to through the Anthropic MCP connector API. These servers give developers and end users remote access to third-party services and tools over MCP.

<Note>
  The remote MCP servers listed later on this page are third-party services designed to work with the Claude API. Anthropic does not own, operate, or endorse these servers. Connect only to remote MCP servers you trust, and review each server’s security practices and terms before connecting.
</Note>

## Connecting to remote MCP servers

To connect to a remote MCP server:

1. Review the documentation for the server you want to use.
2. Obtain any authentication credentials the server requires.
3. Follow the connection instructions from the company that provides the server.
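
The steps above leave you with a server URL and, if the server requires one, an access token. The following is a minimal sketch of how those values might be passed to the Claude API. The endpoint, header values, and request fields (`mcp_servers`, `authorization_token`, `mcp_toolset`) follow the MCP connector documentation, and `build_mcp_request` and `send` are hypothetical helper names.

```python
import json
import urllib.request
from typing import Optional

API_URL = "https://api.anthropic.com/v1/messages"
API_VERSION = "2026-10-21"
MCP_BETA = "mcp-client-2025-11-20"


def build_mcp_request(
    api_key: str,
    model: str,
    prompt: str,
    server_name: str,
    server_url: str,
    server_token: Optional[str] = None,
) -> urllib.request.Request:
    """Hypothetical helper: build (but do not send) a request that uses one MCP server."""
    # Server definition: where the server is and what to call it.
    server = {"type": "url", "url": server_url, "name": server_name}
    if server_token:
        # The server's own credential, separate from the Claude API key.
        server["authorization_token"] = server_token

    body = {
        "model": model,
        "max_tokens": 1024,
        "messages": [{"role": "user", "content": prompt}],
        "mcp_servers": [server],
        # Toolset entry: refers to the server by the name given above.
        "tools": [{"type": "mcp_toolset", "mcp_server_name": server_name}],
    }
    return urllib.request.Request(
        API_URL,
        data=json.dumps(body).encode("utf-8"),
        headers={
            "content-type": "application/json",
            "x-api-key": api_key,
            "anthropic-version": API_VERSION,
            "anthropic-beta": MCP_BETA,
        },
        method="POST",
    )


def send(request: urllib.request.Request) -> dict:
    """Hypothetical helper: send the request and decode the JSON response."""
    with urllib.request.urlopen(request, timeout=120) as response:
        return json.load(response)
```

To try it, pass the result of `build_mcp_request(...)` to `send`, reading the API key and server token from environment variables rather than hard-coding them. Keeping the two functions separate lets you inspect the request before any credentials leave your machine.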

For more information about using remote MCP servers with the Claude API, see [MCP connector](https://platform.claude.com/docs/en/agents-and-tools/mcp-connector).

<Note>
  Once connected, remote MCP tools follow the same triggering behavior as any other tool. See [When Claude uses MCP tools](https://platform.claude.com/docs/en/agents-and-tools/mcp-connector#when-claude-uses-mcp-tools).
</Note>
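
Connecting a server makes its tools available, but Claude may still answer without calling them. One way to check what happened is to scan the response's content blocks, as in the sketch below. It assumes MCP calls appear as `mcp_tool_use` and `mcp_tool_result` blocks with the fields shown, which you should confirm in the MCP connector documentation. The `summarize_mcp_calls` helper and the sample content, including the server and tool names, are hypothetical.

```python
def summarize_mcp_calls(content: list) -> list:
    """Hypothetical helper: list each MCP tool call and whether it reported an error."""
    # Assumed result shape: tool_use_id points back to the id of the call.
    errors = {
        block["tool_use_id"]: block.get("is_error", False)
        for block in content
        if block.get("type") == "mcp_tool_result"
    }
    # is_error is None when no matching result block was found.
    return [
        {
            "server": block["server_name"],
            "tool": block["name"],
            "is_error": errors.get(block["id"]),
        }
        for block in content
        if block.get("type") == "mcp_tool_use"
    ]


# Hypothetical content, written by hand for illustration (not a real response).
sample_content = [
    {
        "type": "mcp_tool_use",
        "id": "call_1",
        "name": "search_docs",
        "server_name": "example-mcp",
        "input": {"query": "rate limits"},
    },
    {"type": "mcp_tool_result", "tool_use_id": "call_1", "is_error": False, "content": []},
    {"type": "text", "text": "Here is what I found."},
]

print(summarize_mcp_calls(sample_content))
# [{'server': 'example-mcp', 'tool': 'search_docs', 'is_error': False}]
```

Under these assumptions, an empty list means the response contains no MCP tool calls.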

## Remote MCP server examples

<MCPServersTable />

<Note>
  **Looking for more?** [Find hundreds more MCP servers on GitHub](https://github.com/modelcontextprotocol/servers).
</Note>
